---
name: audit-support
description: Support SOX 404 compliance with control testing methodology, sample selection, and documentation standards. Use when generating testing workpapers, selecting audit samples, classifying control deficiencies, or preparing for internal or external audits.
user-invocable: false
---

# Audit Support

**Important**: This skill assists with SOX compliance workflows but does not provide audit or legal advice. All testing workpapers and assessments should be reviewed by qualified financial professionals. While "significance" and "materiality" are context-specific concepts that are ultimately assessed by auditors, this skill is intended to assist professionals in the creation and evaluation of effective internal controls and documentation for audits.

This skill covers SOX 404 control testing methodology, sample selection approaches, testing documentation standards, control deficiency classification, and common control types.

## SOX 404 Control Testing Methodology

### Overview

SOX Section 404 requires management to assess the effectiveness of internal control over financial reporting (ICFR). The assessment involves six steps:

1. **Scoping:** Identify significant accounts and relevant assertions
2. **Risk assessment:** Evaluate the risk of material misstatement for each significant account
3. **Control identification:** Document the controls that address each risk
4. **Testing:** Test the design and operating effectiveness of key controls
5. **Evaluation:** Assess whether any deficiencies exist and their severity
6. **Reporting:** Document the assessment and any material weaknesses

### Scoping Significant Accounts

An account is significant if there is more than a remote likelihood that it could contain a misstatement that is material (individually or in aggregate).

**Quantitative factors:**
- Account balance exceeds the materiality threshold (typically 3-5% of a key benchmark such as pre-tax income; the percentage depends on the benchmark chosen)
- Transaction volume is high, increasing the risk of error
- Account is subject to significant estimates or judgment

**Qualitative factors:**
- Account involves complex accounting (revenue recognition, derivatives, pensions)
- Account is susceptible to fraud (cash, revenue, related-party transactions)
- Account has had prior misstatements or audit adjustments
- Account involves significant management judgment or estimates
- New account or significantly changed process
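These factors can be applied as a first-pass screen that records why each account was flagged. The following is a minimal sketch; the `Account` fields, the 5% rate, and the 10,000-transaction cutoff are illustrative assumptions to be replaced with your own scoping criteria.

```python
from dataclasses import dataclass, field
from decimal import Decimal


@dataclass
class Account:
    # Hypothetical fields, for illustration only.
    name: str
    balance: Decimal
    txn_count: int
    qualitative_flags: set = field(default_factory=set)


def scoping_reasons(acct, benchmark, pct=Decimal("0.05"), high_volume=10_000):
    """Return the reasons an account may be significant (empty list if none)."""
    threshold = benchmark * pct  # Assumed rate: 5% of the benchmark
    reasons = []
    if abs(acct.balance) > threshold:
        reasons.append("balance exceeds threshold")
    if acct.txn_count >= high_volume:  # Assumed volume cutoff
        reasons.append("high transaction volume")
    # Any qualitative factor flags the account regardless of size.
    reasons.extend(sorted(acct.qualitative_flags))
    return reasons


cash = Account("Cash", Decimal("200000"), 500, {"fraud susceptibility"})
print(scoping_reasons(cash, benchmark=Decimal("10000000")))  # ['fraud susceptibility']
```

Returning reasons instead of a yes/no flag keeps the scoping rationale available for the workpaper.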

### Relevant Assertions by Account Type

| Account Type | Key Assertions |
|-------------|---------------|
| Revenue | Occurrence, Completeness, Accuracy, Cut-off |
| Accounts Receivable | Existence, Valuation (allowance), Rights |
| Inventory | Existence, Valuation, Completeness |
| Fixed Assets | Existence, Valuation, Completeness, Rights |
| Accounts Payable | Completeness, Accuracy, Existence |
| Accrued Liabilities | Completeness, Valuation, Accuracy |
| Equity | Completeness, Accuracy, Presentation |
| Financial Close/Reporting | Presentation, Accuracy, Completeness |
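
One way to use this table is to check a control matrix for key assertions that no control addresses. The sketch below encodes two rows of the table; the control IDs and the tuple layout of the matrix are hypothetical.

```python
# Two rows of the assertion table; extend with the remaining account types.
KEY_ASSERTIONS = {
    "Revenue": {"Occurrence", "Completeness", "Accuracy", "Cut-off"},
    "Accounts Payable": {"Completeness", "Accuracy", "Existence"},
}


def uncovered_assertions(controls):
    """Map each account type to the key assertions no control addresses."""
    covered = {}
    for _control_id, account, assertions in controls:
        covered.setdefault(account, set()).update(assertions)
    gaps = {}
    for account, required in KEY_ASSERTIONS.items():
        missing = required - covered.get(account, set())
        if missing:
            gaps[account] = sorted(missing)
    return gaps


# Hypothetical control matrix rows: (control ID, account type, assertions).
matrix = [
    ("REV-01", "Revenue", {"Occurrence", "Accuracy"}),
    ("REV-02", "Revenue", {"Completeness"}),
    ("AP-01", "Accounts Payable", {"Completeness", "Accuracy", "Existence"}),
]
print(uncovered_assertions(matrix))  # {'Revenue': ['Cut-off']}
```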

### Design Effectiveness vs Operating Effectiveness

**Design effectiveness:** Is the control properly designed to prevent or detect a material misstatement in the relevant assertion?
- Evaluated through walkthroughs (trace a transaction end-to-end through the process)
- Confirm the control is placed at the right point in the process
- Confirm the control addresses the identified risk
- Performed at least annually, or when processes change

**Operating effectiveness:** Did the control actually operate as designed throughout the testing period?
- Evaluated through testing (inspection, observation, re-performance, inquiry); inquiry alone is not sufficient evidence
- Requires sufficient sample sizes to support a conclusion
- Must cover the full period of reliance

## Sample Selection Approaches

### Random Selection

**When to use:** Default method for transaction-level controls with large populations.

**Method:**
1. Define the population (all transactions subject to the control during the period)
2. Number each item in the population sequentially
3. Use a random number generator to select sample items
4. Ensure no bias in selection (all items have equal probability)

**Advantages:** Statistically valid, defensible, no selection bias

**Disadvantages:** May miss high-risk items, requires complete population listing
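
The random selection method can be sketched as follows, assuming the population is already a complete list. The function name, invoice IDs, and seed value are hypothetical.

```python
import random


def random_sample(population, size, seed):
    """Select `size` items without replacement, each with equal probability."""
    if size > len(population):
        raise ValueError("sample size exceeds population size")
    rng = random.Random(seed)  # A recorded seed lets a reviewer re-run the draw
    # Number items 1..N and draw distinct item numbers.
    numbers = sorted(rng.sample(range(1, len(population) + 1), size))
    return [(n, population[n - 1]) for n in numbers]


# Hypothetical population of 1,000 invoice IDs.
invoices = [f"INV-{i:04d}" for i in range(1, 1001)]
for number, invoice in random_sample(invoices, size=25, seed=2024):
    print(number, invoice)
```

Keep the population listing, the seed, and the selected items together in the workpaper so the selection can be re-performed.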

### Targeted (Judgmental) Selection

**When to use:** Supplement to random selection for risk-based testing; primary method when population is small or highly varied.

**Method:**
1. Identify items with specific risk characteristics:
   - High dollar amount (above a defined threshold)
   - Unusual or non-standard transactions
   - Period-end transactions (cut-off risk)
   - Related-party transactions
   - Manual or override transactions
   - New vendor/customer transactions
2. Select items matching risk criteria
3. Document rationale for each targeted selection

**Advantages:** Focuses on highest-risk items, efficient use of testing effort

**Disadvantages:** Not statistically representative (results cannot be projected to the full population), may over-represent certain risks
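
A minimal sketch of targeted selection that records the rationale for each pick. The record fields, flag names, dollar threshold, and five-day cut-off window are assumptions.

```python
from datetime import date, timedelta

# Hypothetical flag names for the non-numeric risk characteristics.
RISK_FLAGS = ("non_standard", "related_party", "manual_override", "new_counterparty")


def targeted_selection(txns, threshold, period_end, cutoff_days=5):
    """Return (transaction ID, rationale list) for each item meeting a risk criterion."""
    window = timedelta(days=cutoff_days)  # Assumed cut-off window
    selected = []
    for txn in txns:
        reasons = []
        if abs(txn["amount"]) > threshold:
            reasons.append("high_dollar")
        # Dates on either side of period end carry cut-off risk.
        if abs(txn["date"] - period_end) <= window:
            reasons.append("period_end")
        reasons.extend(f for f in RISK_FLAGS if f in txn.get("flags", ()))
        if reasons:
            selected.append((txn["id"], reasons))
    return selected


txns = [
    {"id": "T1", "amount": 250_000, "date": date(2024, 6, 3)},
    {"id": "T2", "amount": 900, "date": date(2024, 12, 30), "flags": {"manual_override"}},
    {"id": "T3", "amount": 1_200, "date": date(2024, 4, 9)},
]
print(targeted_selection(txns, threshold=100_000, period_end=date(2024, 12, 31)))
# [('T1', ['high_dollar']), ('T2', ['period_end', 'manual_override'])]
```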

### Haphazard Selection

**When to use:** When random selection is impractical (no sequential population listing) and population is relatively homogeneous.

**Method:**
1. Select items without any specific pattern or bias
2. Ensure selections are spread across the full population period
3. Avoid unconscious bias (don't always pick items at the top, round numbers, etc.)

**Advantages:** Simple, no technology required

**Disadvantages:** Not statistically valid, susceptible to unconscious bias
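
Haphazard picks are made by hand, but they can be reviewed afterward for gaps in period coverage and a lean toward round numbers. This sketch assumes a calendar fiscal year and treats multiples of 1,000 as round; both choices and the sample data are illustrative.

```python
from collections import Counter
from datetime import date


def review_spread(selections):
    """Return (quarters with no selection, share of round-number amounts)."""
    # Assumes a calendar fiscal year.
    per_quarter = Counter((d.month - 1) // 3 + 1 for d, _ in selections)
    empty_quarters = [q for q in range(1, 5) if per_quarter[q] == 0]
    # Assumed definition of "round": an exact multiple of 1,000.
    round_count = sum(1 for _, amount in selections if amount % 1000 == 0)
    return empty_quarters, round_count / len(selections)


# Hypothetical selections: (transaction date, amount).
picks = [
    (date(2024, 1, 15), 5000),
    (date(2024, 2, 3), 1234),
    (date(2024, 8, 20), 2000),
    (date(2024, 11, 5), 987),
]
print(review_spread(picks))  # ([2], 0.5)
```

A check like this can surface obvious bias, but it does not make the sample statistically valid.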

### Systematic Selection

**When to use:** When population is sequential and you want even coverage across the period.

**Method:**
1. Calculate the sampling interval: Population size / Sample size
2. Select a random starting point within the first interval
3. Select every Nth item from the starting point

**Example:** Population of 1,000, sample of 25 → interval of 40. Random start: item 17. Select items 17, 57, 97, 137, ...

**Advantages:** Even coverage across population, simple to execute

**Disadvantages:** Periodic patterns in the population could bias results
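
A minimal sketch of systematic selection that reproduces the 1,000-item example. The function name and parameters are hypothetical, and rounding the interval down is an assumed convention.

```python
import random


def systematic_sample(population_size, sample_size, start=None, seed=None):
    """Return 1-based item numbers chosen at a fixed interval."""
    if not 1 <= sample_size <= population_size:
        raise ValueError("sample size must be between 1 and the population size")
    interval = population_size // sample_size  # Assumed convention: round down
    if start is None:
        # Random starting point within the first interval (inclusive).
        start = random.Random(seed).randint(1, interval)
    if not 1 <= start <= interval:
        raise ValueError("start must fall within the first interval")
    return [start + k * interval for k in range(sample_size)]


print(systematic_sample(1000, 25, start=17)[:4])  # [17, 57, 97, 137]
```

When the population does not divide evenly, items numbered above `interval * sample_size` can never be selected, so check whether that tail (often the last days of the period) needs separate coverage.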

### Sample Size Guidance

| Control Frequency | Expected Population | Low Risk Sample | Moderate Risk Sample | High Risk Sample |
|------------------|--------------------|-----------------|--------------------|-----------------|
| Annual | 1 | 1 | 1 | 1 |
| Quarterly | 4 | 2 | 2 | 3 |
| Monthly | 12 | 2 | 3 | 4 |
| Weekly | 52 | 5 | 8 | 15 |
| Daily | ~250 | 20 | 30 | 40 |
| Per-transaction (small pop.) | < 250 | 20 | 30 | 40 |
| Per-transaction (large pop.) | 250+ | 25 | 40 | 60 |

**Factors increasing sample size:**
- Higher inherent risk in the account/process
- Control is the sole control addressing a significant risk (no redundancy)
- Prior period control deficiency identified
- New control (not tested in prior periods)
- External auditor reliance on management testing
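
The table and factors can be combined into a lookup. The sizes come from the table; moving up one risk column when any increasing factor applies, and capping the sample at the population size, are assumed rules for illustration.

```python
RISK_LEVELS = ("low", "moderate", "high")

# Sample sizes from the guidance table: (low, moderate, high).
SAMPLE_SIZES = {
    "annual": (1, 1, 1),
    "quarterly": (2, 2, 3),
    "monthly": (2, 3, 4),
    "weekly": (5, 8, 15),
    "daily": (20, 30, 40),
    "txn-small": (20, 30, 40),
    "txn-large": (25, 40, 60),
}


def sample_size(frequency, risk, population=None, increasing_factor=False):
    """Look up a starting sample size for a control."""
    if frequency == "per-transaction":
        if population is None:
            raise ValueError("population is required for per-transaction controls")
        frequency = "txn-large" if population >= 250 else "txn-small"
    level = RISK_LEVELS.index(risk)
    if increasing_factor:
        # Assumed rule: move up one risk column, stopping at "high".
        level = min(level + 1, len(RISK_LEVELS) - 1)
    size = SAMPLE_SIZES[frequency][level]
    # Assumed rule: never sample more items than exist.
    return size if population is None else min(size, population)


print(sample_size("weekly", "moderate"))  # 8
print(sample_size("per-transaction", "low", population=1000, increasing_factor=True))  # 40
```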

## Testing Documentation Standards

### Workpaper Requirements

Every control test should be documented with:

1. **Control identification:**
   - Control number/ID
   - Control description (what is done, by whom, how often)
   - Control type (manual, automated, IT-dependent manual)
   - Control frequency
   - Risk and assertion addressed

2. **Test design:**
   - Test objective (what you are trying to determine)
   - Test procedures (step-by-step instructions)
   - Expected evidence (what you expect to see if the control is effective)
   - Sample selection methodology and rationale

3. **Test execution:**
   - Population description and size
   - Sample selection details (method, items selected)
   - Results for each sample item (pass/fail with specific evidence examined)
   - Exceptions noted with full description

4. **Conclusion:**
   - Overall assessment (effective / deficiency / significant deficiency / material weakness)
   - Basis for conclusion
   - Impact assessment for any exceptions
   - Compensating controls considered (if applicable)

5. **Sign-off:**
   - Tester name and date
   - Reviewer name and date
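
These requirements can serve as a completeness check before a workpaper is filed. The sketch assumes a workpaper is stored as nested dictionaries; all key names are hypothetical.

```python
# Hypothetical keys mirroring the five workpaper sections.
REQUIRED = {
    "control": ["id", "description", "type", "frequency", "risk_and_assertion"],
    "design": ["objective", "procedures", "expected_evidence", "sampling_method"],
    "execution": ["population", "selections", "results", "exceptions"],
    "conclusion": ["assessment", "basis"],
    "signoff": ["tester", "tester_date", "reviewer", "reviewer_date"],
}


def missing_fields(workpaper):
    """List required fields that are absent or blank, as 'section.field'."""
    # An empty exceptions list is valid: it records that none were found.
    missing = [
        f"{section}.{name}"
        for section, names in REQUIRED.items()
        for name in names
        if workpaper.get(section, {}).get(name) in (None, "")
    ]
    # An impact assessment is required only when exceptions exist.
    has_exceptions = workpaper.get("execution", {}).get("exceptions")
    if has_exceptions and not workpaper.get("conclusion", {}).get("impact"):
        missing.append("conclusion.impact")
    return missing


draft = {s: {n: "done" for n in names} for s, names in REQUIRED.items()}
draft["execution"]["exceptions"] = ["Item 7: approval missing"]
del draft["signoff"]["reviewer_date"]
print(missing_fields(draft))  # ['signoff.reviewer_date', 'conclusion.impact']
```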

### Evidence Standards

**Sufficient evidence includes:**
- Screenshots showing system-enforced controls
- Signed/initialed approval documents
- Email approvals with identifiable approver and date
- System audit logs showing who performed the action and when
- Re-performed calculations with matching results
- Observation notes (with date, location, observer)

**Insufficient evidence includes:**
- Verbal confirmations alone (must be corroborated)
- Undated documents
- Evidence without identifiable performer/approver
- Generic system reports without date/time stamps
- "Per discussion with [name]" without corroborating documentation
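
The insufficiency criteria reduce to three questions: is the item dated, is it attributable, and is any verbal evidence corroborated? A minimal sketch, with hypothetical field names and evidence kinds:

```python
from datetime import date

# Hypothetical labels for evidence that cannot stand alone.
NEEDS_CORROBORATION = {"verbal", "discussion"}


def evidence_gaps(item):
    """Return the reasons an evidence item may be insufficient."""
    gaps = []
    if item.get("kind") in NEEDS_CORROBORATION and not item.get("corroborated_by"):
        gaps.append("uncorroborated")
    if item.get("dated") is None:
        gaps.append("undated")
    if not item.get("performer"):
        gaps.append("no identifiable performer/approver")
    return gaps


email = {"kind": "email", "dated": date(2024, 5, 2), "performer": "Controller"}
note = {"kind": "discussion", "performer": "AP Manager"}
print(evidence_gaps(email))  # []
print(evidence_gaps(note))  # ['uncorroborated', 'undated']
```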

### Workpaper Organization

Organize testing files by control area:

```
SOX Testing/
├── [Year]/
│   ├── Scoping and Risk Assessment/
│   ├── Revenue Cycle/
│   │   ├── Control Matrix
│   │   ├── Walkthrough Documentation
│   │   ├── Test Workpapers (one per control)
│   │   └── Supporting Evidence
│   ├── Procure to Pay/
│   ├── Payroll/
│   ├── Financial Close/
│   ├── Treasury/
│   ├── Fixed Assets/
│   ├── IT General Controls/
│   ├── Entity Level Controls/
│   └── Summary and Conclusions/
│       ├── Deficiency Evaluation
│       └── Management Assessment
```
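
This layout can be scaffolded with a short script. The sketch assumes every entry is a folder and that the four subfolders shown under Revenue Cycle repeat for each control area; the function name is hypothetical.

```python
import tempfile
from pathlib import Path

CONTROL_AREAS = [
    "Revenue Cycle", "Procure to Pay", "Payroll", "Financial Close",
    "Treasury", "Fixed Assets", "IT General Controls", "Entity Level Controls",
]
# Assumption: each control area uses the Revenue Cycle subfolders.
AREA_SUBFOLDERS = [
    "Control Matrix", "Walkthrough Documentation",
    "Test Workpapers", "Supporting Evidence",
]


def scaffold(root, year):
    """Create the folder tree for one year and return the year directory."""
    base = Path(root) / "SOX Testing" / str(year)
    folders = [base / "Scoping and Risk Assessment"]
    folders += [base / a / s for a in CONTROL_AREAS for s in AREA_SUBFOLDERS]
    folders += [
        base / "Summary and Conclusions" / s
        for s in ("Deficiency Evaluation", "Management Assessment")
    ]
    for folder in folders:
        folder.mkdir(parents=True, exist_ok=True)  # Safe to re-run
    return base


# Demonstrate in a temporary directory that is removed afterward.
with tempfile.TemporaryDirectory() as tmp:
    print(len(list(scaffold(tmp, 2024).iterdir())))  # 10
```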

## Control Deficiency Classification

### Deficiency

A deficiency in internal control exists when the design or operation of a control does not allow management or employees, in the normal course of performing their assigned functions, to prevent or detect misstatements on a timely basis.

**Evaluation factors:**
- What is the likelihood that the control failure could result in a misstatement?
- What is the magnitude of the potential misstatement?
- Is there a compensating control that mitigates the deficiency?

### Significant Deficiency

A deficiency, or combination of deficiencies, that is less severe than a material weakness yet important enough to merit attention by those charged with governance.

**Indicators:**
- The deficiency could result in a misstatement that is more than inconsequential but less than material
- There is more than a remote (but less than reasonably possible) likelihood of a material misstatement
- The control is a key control and the deficiency is not fully mitigated by compensating controls
- Individually minor deficiencies together represent a significant concern

### Material Weakness

A deficiency, or combination of deficiencies, such that there is a reasonable possibility that a material misstatement of the financial statements will not be prevented or detected on a timely basis.

**Indicators:**
- Identification of fraud committed by senior management, regardless of magnitude
- Restatement of previously issued financial statements to correct a material error
- Identification by the auditor of a material misstatement that would not have been detected by the company's controls
- Ineffective oversight of financial reporting by the audit committee
- Deficiency in a pervasive control (entity-level, IT general control) affecting multiple processes
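
The likelihood and magnitude questions can be arranged as a preliminary triage that feeds the evaluator's judgment. In this sketch, `likelihood` is one of "remote", "more than remote" or "reasonably possible", the evaluator supplies the line for "inconsequential" as a share of materiality, and `exposure` is the potential misstatement after considering compensating controls.

```python
def triage(likelihood, exposure, materiality, inconsequential_pct,
           mw_indicator=False):
    """Suggest a starting classification from likelihood and magnitude."""
    # Indicators such as senior management fraud bypass the magnitude test.
    if mw_indicator:
        return "material weakness"
    # A remote likelihood of misstatement leaves it as a deficiency.
    if likelihood == "remote":
        return "deficiency"
    if exposure >= materiality:
        if likelihood == "reasonably possible":
            return "material weakness"
        # More than remote but less than reasonably possible.
        return "significant deficiency"
    # Evaluator's line between inconsequential and more than inconsequential.
    if exposure > materiality * inconsequential_pct:
        return "significant deficiency"
    return "deficiency"


print(triage("reasonably possible", exposure=300_000, materiality=1_000_000, inconsequential_pct=0.20))  # significant deficiency
print(triage("reasonably possible", exposure=1_500_000, materiality=1_000_000, inconsequential_pct=0.20))  # material weakness
```

Severity depends on the potential misstatement, not on whether a misstatement actually occurred, so `exposure` should not be limited to errors found in the sample.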

### Deficiency Aggregation

Deficiencies that are not significant individually may be significant in combination:

1. Identify all deficiencies in the same process or affecting the same assertion
2. Evaluate whether the combined effect could result in a material misstatement
3. Consider whether deficiencies in compensating controls exacerbate other deficiencies
4. Document the aggregation analysis and conclusion
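
The first two steps can be sketched as a grouping exercise. The record fields and amounts are hypothetical, and simple addition of exposures is an assumption that overstates the total when exposures overlap.

```python
from collections import defaultdict


def aggregate(deficiencies, materiality):
    """Return groups of two or more deficiencies whose combined exposure is material."""
    groups = defaultdict(list)
    for d in deficiencies:
        # Each deficiency is grouped once by process and once by assertion.
        groups[("process", d["process"])].append(d)
        groups[("assertion", d["assertion"])].append(d)
    flagged = {}
    for key, members in groups.items():
        total = sum(d["exposure"] for d in members)  # Assumes no overlap
        if len(members) > 1 and total >= materiality:
            flagged[key] = (total, [d["id"] for d in members])
    return flagged


# Hypothetical deficiency log.
log = [
    {"id": "D1", "process": "Procure to Pay", "assertion": "Completeness", "exposure": 300_000},
    {"id": "D2", "process": "Procure to Pay", "assertion": "Accuracy", "exposure": 250_000},
    {"id": "D3", "process": "Payroll", "assertion": "Accuracy", "exposure": 100_000},
]
print(aggregate(log, materiality=500_000))
# {('process', 'Procure to Pay'): (550000, ['D1', 'D2'])}
```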

### Remediation

For each identified deficiency:

1. **Root cause analysis:** Why did the control fail? (design gap, execution failure, staffing, training, system issue)
2. **Remediation plan:** Specific actions to fix the control (redesign, additional training, system enhancement, added review)
3. **Timeline:** Target date for remediation completion
4. **Owner:** Person responsible for implementing the remediation
5. **Validation:** How and when the remediated control will be re-tested to confirm effectiveness
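
The five elements map naturally onto a tracking record. A minimal sketch, in which the class, field names, status labels, and sample values are assumptions:

```python
from dataclasses import dataclass
from datetime import date


@dataclass
class Remediation:
    # Hypothetical record with one field per remediation element.
    deficiency_id: str
    root_cause: str
    plan: str
    target_date: date
    owner: str
    retest_passed: bool = False

    def status(self, as_of):
        """An item closes only after a successful re-test."""
        if self.retest_passed:
            return "validated"
        return "overdue" if as_of > self.target_date else "open"


item = Remediation("D1", "training", "retrain AP staff", date(2024, 9, 30), "AP Manager")
print(item.status(date(2024, 10, 15)))  # overdue
```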

## Common Control Types

### IT General Controls (ITGCs)

Controls over the IT environment that support the reliable functioning of application controls and automated processes.

**Access Controls:**
- User access provisioning (new access requests require approval)
- User access de-provisioning (access for terminated users removed promptly)
- Privileged access management (admin/superuser access restricted and monitored)
- Periodic access reviews (user access recertified on a defined schedule)
- Password policies (complexity, rotation, lockout)
- Segregation of duties enforcement (conflicting access prevented)
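
De-provisioning can be tested by comparing termination dates with account disable dates. This sketch assumes a three-calendar-day policy limit and a termination list already filtered to users who held an account; the user IDs are hypothetical.

```python
from datetime import date


def late_deprovisioning(terminations, disabled_on, as_of, limit_days=3):
    """Map each exception user to the days access remained after termination."""
    exceptions = {}
    for user, terminated in terminations.items():
        # No disable date means access is still active as of the test date.
        ended = disabled_on.get(user, as_of)
        days = (ended - terminated).days
        if days > limit_days:  # Assumed policy limit
            exceptions[user] = days
    return exceptions


terminations = {"u1": date(2024, 3, 1), "u2": date(2024, 3, 1), "u3": date(2024, 6, 20)}
disabled_on = {"u1": date(2024, 3, 2), "u2": date(2024, 3, 15)}
print(late_deprovisioning(terminations, disabled_on, as_of=date(2024, 6, 30)))
# {'u2': 14, 'u3': 10}
```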

**Change Management:**
- Change requests documented and approved before implementation
- Changes tested in a non-production environment before promotion
- Separation of development and production environments
- Emergency change procedures (documented, approved post-implementation)
- Change review and post-implementation validation
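
Several of these attributes can be checked from change ticket data. In this sketch the ticket fields are hypothetical, exempting emergency changes from pre-deployment testing is an assumption, and comparing developer to deployer is an assumed proxy for separation of development and production.

```python
from datetime import date


def change_exceptions(change):
    """Return attribute failures for one change ticket (hypothetical fields)."""
    issues = []
    deployed = change["deployed_on"]
    emergency = change.get("emergency", False)
    approved, tested = change.get("approved_on"), change.get("tested_on")
    if approved is None:
        issues.append("no approval")
    elif approved > deployed and not emergency:
        # Only emergency changes may be approved after implementation.
        issues.append("approved after deployment")
    # Assumption: emergency changes are exempt from pre-deployment testing.
    if not emergency and (tested is None or tested > deployed):
        issues.append("not tested before promotion")
    # Assumed proxy for separation of development and production.
    if change["developer"] == change["deployer"]:
        issues.append("developer deployed own change")
    return issues


ticket = {
    "developer": "dev1", "deployer": "dev1", "deployed_on": date(2024, 7, 10),
    "approved_on": date(2024, 7, 12), "tested_on": date(2024, 7, 8),
}
print(change_exceptions(ticket))
# ['approved after deployment', 'developer deployed own change']
```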

**IT Operations:**
- Batch job monitoring and exception handling
- Backup and recovery procedures (regular backups, tested restores)
- System availability and performance monitoring
- Incident management and escalation procedures
- Disaster recovery planning and testing

### Manual Controls

Controls performed by people using judgment, typically involving review and approval.

**Examples:**
- Management review of financial statements and key metrics
- Supervisory approval of journal entries above a threshold
- Three-way match verification (PO, receipt, invoice)
- Account reconciliation preparation and review
- Physical inventory observation and count
- Vendor master data change approval
- Customer credit approval

**Key attributes to test:**
- Was the control performed by the right person (proper authority)?
- Was it performed within the required timeframe?
- Is there evidence of the review (signature, initials, email, system log)?
- Did the reviewer have sufficient information to perform an effective review?
- Were exceptions identified and appropriately addressed?
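
The first three attributes lend themselves to a scripted check, sketched here for supervisory approval of journal entries. The field names, 50,000 threshold, five-day limit, and rule that a preparer cannot approve their own entry are assumptions.

```python
from datetime import date


def approval_exceptions(entry, authorized, threshold=50_000, max_days=5):
    """Check authority, timeliness, and evidence for one journal entry."""
    if abs(entry["amount"]) <= threshold:  # Assumed approval threshold
        return []  # The control does not apply
    issues = []
    approver = entry.get("approver")
    # Assumption: self-approval fails the authority attribute.
    if approver not in authorized or approver == entry["preparer"]:
        issues.append("improper authority")
    approved = entry.get("approved_on")
    if approved is None or (approved - entry["prepared_on"]).days > max_days:
        issues.append("not timely")
    if not entry.get("evidence"):
        issues.append("no evidence of review")
    return issues


je = {
    "amount": 120_000, "preparer": "staff1", "approver": "controller",
    "prepared_on": date(2024, 3, 28), "approved_on": date(2024, 4, 10),
    "evidence": "system log",
}
print(approval_exceptions(je, authorized={"controller", "cfo"}))  # ['not timely']
```

Whether the reviewer had sufficient information and followed up on exceptions still requires inspecting the support by hand.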

### Automated Controls

Controls enforced by IT systems without human intervention.

**Examples:**
- System-enforced approval workflows (cannot proceed without required approvals)
- Three-way match automation (system blocks payment if PO/receipt/invoice don't match)
- Duplicate payment detection (system flags or blocks duplicate invoices)
- Credit limit enforcement (system prevents orders exceeding credit limit)
- Automated calculations (depreciation, amortization, interest, tax)
- System-enforced segregation of duties (conflicting roles prevented)
- Input validation controls (required fields, format checks, range checks)
- Automated reconciliation matching

**Testing approach:**
- Test design: Confirm the system configuration enforces the control as intended
- Test operating effectiveness: If the system configuration has not changed, one test of the control is typically sufficient for the period, provided change management ITGCs are also tested
- Verify change management ITGCs are effective (if the system changed, re-test the control)
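
One way to test an automated control is to re-perform its rule for each scenario and compare the expected outcome with what the system did. The sketch uses three-way match; the 2% price tolerance, field names, and observed results are hypothetical and should come from your system's configuration and test evidence.

```python
from decimal import Decimal


def should_block(po, received_qty, invoice, price_tolerance=Decimal("0.02")):
    """Re-perform a three-way match; True means payment should be blocked."""
    # The invoice cannot bill more than was ordered or received.
    if invoice["qty"] > min(po["qty"], received_qty):
        return True
    # Assumed tolerance: unit price within 2% of the PO price.
    return abs(invoice["price"] - po["price"]) > po["price"] * price_tolerance


po = {"qty": 100, "price": Decimal("10.00")}
# Hypothetical scenarios: (name, received qty, invoice, system blocked?).
scenarios = [
    ("clean match", 100, {"qty": 100, "price": Decimal("10.00")}, False),
    ("short receipt", 90, {"qty": 100, "price": Decimal("10.00")}, True),
    ("price variance", 100, {"qty": 100, "price": Decimal("10.50")}, False),
]
mismatches = [
    name for name, received, invoice, blocked in scenarios
    if should_block(po, received, invoice) != blocked
]
print(mismatches)  # ['price variance']
```

Including one passing case and one case per failure condition shows that the control both allows valid items and blocks invalid ones.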

### IT-Dependent Manual Controls

Manual controls that rely on the completeness and accuracy of system-generated information.

**Examples:**
- Management review of a system-generated exception report
- Supervisor review of a system-generated aging report to assess reserves
- Reconciliation using system-generated trial balance data
- Approval of transactions identified by a system-generated workflow

**Testing approach:**
- Test the manual control (review, approval, follow-up on exceptions)
- Also test the completeness and accuracy of the underlying report or data (Information Produced by the Entity, or IPE)
- IPE testing confirms the data the reviewer relied on was complete and accurate
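
IPE testing can be sketched as a two-way comparison between the report and an independent extract of the source data. The sketch assumes both sides share a unique record ID; the IDs and amounts are hypothetical.

```python
from decimal import Decimal


def compare_ipe(source, report):
    """Compare {record ID: amount} mappings; assumes IDs are unique."""
    return {
        # Completeness: source records that never reached the report.
        "missing_from_report": sorted(source.keys() - report.keys()),
        # Accuracy: report records with no support in the source.
        "not_in_source": sorted(report.keys() - source.keys()),
        # Accuracy: records on both sides with different amounts.
        "amount_differs": sorted(
            k for k in source.keys() & report.keys() if source[k] != report[k]
        ),
    }


# Hypothetical subledger extract and aging report.
subledger = {"A1": Decimal("100.00"), "A2": Decimal("250.00"), "A3": Decimal("75.00")}
aging = {"A1": Decimal("100.00"), "A2": Decimal("205.00")}
print(compare_ipe(subledger, aging))
# {'missing_from_report': ['A3'], 'not_in_source': [], 'amount_differs': ['A2']}
```

Comparing at the record level catches offsetting errors that agreeing totals alone would miss.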

### Entity-Level Controls

Broad controls that operate at the organizational level and affect multiple processes.

**Examples:**
- Tone at the top / code of conduct
- Risk assessment process
- Audit committee oversight of financial reporting
- Internal audit function and activities
- Fraud risk assessment and anti-fraud programs
- Whistleblower/ethics hotline
- Management monitoring of control effectiveness
- Financial reporting competence (staffing, training, qualifications)
- Period-end financial reporting process (close procedures, GAAP compliance reviews)

**Significance:**
- Entity-level controls can mitigate but typically cannot replace process-level controls
- Ineffective entity-level controls (especially audit committee oversight and tone at the top) are strong indicators of a material weakness
- Effective entity-level controls may reduce the extent of testing needed for process-level controls
