---
name: close-management
description: Manage the month-end close process with task sequencing, dependencies, and status tracking. Use when planning the close calendar, tracking close progress, identifying blockers, or sequencing close activities by day.
user-invocable: false
---

# Close Management

**Important**: This skill assists with close management workflows but does not provide financial advice. All close activities should be reviewed by qualified financial professionals.

This skill covers the month-end close checklist, task sequencing and dependencies, status tracking, and common close activities organized by day.

## Month-End Close Checklist

### Pre-Close (Last 2-3 Business Days of the Month)

- [ ] Send close calendar and deadline reminders to all contributors
- [ ] Confirm cut-off procedures with AP, AR, payroll, and treasury
- [ ] Verify all sub-systems are processing normally (ERP, payroll, banking)
- [ ] Complete preliminary bank reconciliation (all but last-day activity)
- [ ] Review open purchase orders for potential accrual needs
- [ ] Confirm payroll processing schedule aligns with close timeline
- [ ] Collect information for any known unusual transactions
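
The close calendar has to turn "last business days of the month" and "T+N" into real dates. Below is a minimal sketch, assuming a Monday-Friday work week and an explicit holiday list. The function names and the example dates are hypothetical.

```python
from datetime import date, timedelta


def is_business_day(day: date, holidays: set[date]) -> bool:
    # Assumption: Monday-Friday work week plus an explicit holiday list.
    return day.weekday() < 5 and day not in holidays


def close_calendar(
    period_end: date, holidays: set[date], pre_days: int = 3, close_days: int = 5
) -> tuple[list[date], dict[str, date]]:
    """Hypothetical helper: return (pre-close dates, {"T+N": date})."""
    # Walk backward from period end (inclusive) to collect the pre-close days.
    pre_close: list[date] = []
    day = period_end
    while len(pre_close) < pre_days:
        if is_business_day(day, holidays):
            pre_close.append(day)
        day -= timedelta(days=1)

    # Walk forward from the day after period end to label T+1, T+2, ...
    close: dict[str, date] = {}
    day = period_end
    while len(close) < close_days:
        day += timedelta(days=1)
        if is_business_day(day, holidays):
            close[f"T+{len(close) + 1}"] = day
    return sorted(pre_close), close


# Example: the month ends on a Saturday and the following Monday is a holiday.
pre, close = close_calendar(date(2024, 8, 31), holidays={date(2024, 9, 2)})
print(close["T+1"], close["T+5"])  # 2024-09-03 2024-09-09
```

Entities in different countries usually need their own holiday lists, so their T+N dates may differ.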

### Close Day 1 (T+1: First Business Day After Month-End)

- [ ] Confirm all sub-ledger modules have completed period-end processing
- [ ] Run AP accruals for goods/services received but not invoiced
- [ ] Post payroll entries and payroll accrual (if pay period straddles month-end)
- [ ] Record cash receipts and disbursements through month-end
- [ ] Post intercompany transactions and confirm with counterparties
- [ ] Complete bank reconciliation with final bank statement
- [ ] Run fixed asset depreciation
- [ ] Post prepaid expense amortization
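
The payroll accrual, depreciation, and prepaid amortization steps above are mostly arithmetic. This sketch assumes payroll accrues evenly by workday and that depreciation and amortization are straight-line with full months. The helpers and amounts are hypothetical, and your accounting policy may prescribe a different method.

```python
from decimal import ROUND_HALF_UP, Decimal

CENT = Decimal("0.01")


def payroll_accrual(gross_pay: Decimal, days_in_month: int, days_in_period: int) -> Decimal:
    """Share of a straddling pay period earned on or before month-end."""
    # Assumption: pay is earned evenly across the workdays of the pay period.
    share = gross_pay * days_in_month / days_in_period
    return share.quantize(CENT, rounding=ROUND_HALF_UP)


def straight_line_schedule(
    amount: Decimal, months: int, salvage: Decimal = Decimal("0")
) -> list[Decimal]:
    """Monthly charge for a fixed asset or prepaid (assumption: full months only)."""
    base = amount - salvage
    monthly = (base / months).quantize(CENT, rounding=ROUND_HALF_UP)
    # The last month absorbs the rounding so the schedule sums exactly to the base.
    return [monthly] * (months - 1) + [base - monthly * (months - 1)]


accrual = payroll_accrual(Decimal("50000.00"), days_in_month=4, days_in_period=10)
schedule = straight_line_schedule(Decimal("1000.00"), months=3)
print(accrual)  # 20000.00
print([str(m) for m in schedule])  # ['333.33', '333.33', '333.34']
```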

### Close Day 2 (T+2)

- [ ] Complete revenue recognition entries and deferred revenue adjustments
- [ ] Post all remaining accrual journal entries
- [ ] Complete AR subledger reconciliation
- [ ] Complete AP subledger reconciliation
- [ ] Record inventory adjustments (if applicable)
- [ ] Post FX revaluation entries for foreign currency balances
- [ ] Begin balance sheet account reconciliations
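
FX revaluation restates each foreign currency balance at the closing rate and books the difference from its current carrying amount. A minimal sketch follows, assuming monetary balances only, a debit-positive/credit-negative sign convention, and rates quoted as functional currency per unit of foreign currency. The accounts, amounts, and rates are hypothetical.

```python
from dataclasses import dataclass
from decimal import ROUND_HALF_UP, Decimal

CENT = Decimal("0.01")


@dataclass(frozen=True)
class FxBalance:
    """Hypothetical record. Assumption: debits are positive, credits negative."""
    account: str
    currency: str
    foreign_amount: Decimal  # balance in the foreign currency
    book_amount: Decimal     # current carrying amount in the functional currency


def revalue(balances: list[FxBalance], closing_rates: dict[str, Decimal]) -> dict[str, Decimal]:
    """Adjustment per account: positive is an unrealized gain, negative a loss."""
    adjustments: dict[str, Decimal] = {}
    for b in balances:
        restated = (b.foreign_amount * closing_rates[b.currency]).quantize(
            CENT, rounding=ROUND_HALF_UP
        )
        adjustments[b.account] = restated - b.book_amount
    return adjustments


adjustments = revalue(
    [
        FxBalance("AR-EUR", "EUR", Decimal("10000"), Decimal("10800.00")),
        FxBalance("AP-EUR", "EUR", Decimal("-4000"), Decimal("-4360.00")),
    ],
    {"EUR": Decimal("1.10")},
)
print(sum(adjustments.values()))  # 160.00
```

With this sign convention, a stronger foreign currency produces a gain on the receivable and a loss on the payable without any special-casing.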

### Close Day 3 (T+3)

- [ ] Complete all balance sheet reconciliations
- [ ] Post any adjusting journal entries identified during reconciliation
- [ ] Complete intercompany reconciliation and elimination entries
- [ ] Run preliminary trial balance and income statement
- [ ] Perform preliminary flux (period-over-period variance) analysis on the income statement
- [ ] Investigate and resolve material variances
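
Flux analysis needs a rule for which variances count as material. One possible rule is sketched here: flag an account only when the change against the prior period exceeds both an amount and a percentage threshold. The thresholds, account names, and balances are hypothetical placeholders for your own materiality policy.

```python
from decimal import Decimal
from typing import Optional


def flux(
    current: dict[str, Decimal],
    prior: dict[str, Decimal],
    min_amount: Decimal,
    min_pct: Decimal,
) -> list[tuple[str, Decimal, Optional[Decimal]]]:
    """Hypothetical helper: return (account, change, pct change) for material variances."""
    flagged = []
    # Take the union so new and discontinued accounts are both reviewed.
    for account in sorted(current.keys() | prior.keys()):
        cur = current.get(account, Decimal(0))
        pri = prior.get(account, Decimal(0))
        change = cur - pri
        # The percentage is undefined when the prior balance is zero.
        pct = change / abs(pri) if pri else None
        # Assumption: both thresholds must be met; amount alone decides if pct is undefined.
        if abs(change) >= min_amount and (pct is None or abs(pct) >= min_pct):
            flagged.append((account, change, pct))
    return flagged


prior = {"Revenue": Decimal(500000), "Travel": Decimal(20000), "Rent": Decimal(30000)}
current = {
    "Revenue": Decimal(520000),
    "Travel": Decimal(35000),
    "Rent": Decimal(30000),
    "Legal": Decimal(12000),
}
flagged = flux(current, prior, min_amount=Decimal(10000), min_pct=Decimal("0.10"))
print([account for account, _, _ in flagged])  # ['Legal', 'Travel']
```

Revenue moves by more than the amount threshold but only 4%, so it is not flagged under this rule. Switching the rule to "either threshold" would flag it.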

### Close Day 4 (T+4)

- [ ] Post tax provision entries (income tax, sales tax, property tax)
- [ ] Complete equity roll-forward (stock compensation, treasury stock)
- [ ] Finalize all journal entries (soft close)
- [ ] Generate draft financial statements (P&L, balance sheet, cash flow statement)
- [ ] Perform detailed flux analysis and prepare variance explanations
- [ ] Conduct management review of financial statements and key metrics
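
An equity roll-forward checks that the opening balance plus the period's movements equals the closing balance in the GL. A minimal sketch, assuming increases to equity are positive and decreases negative; the movement categories and amounts are hypothetical.

```python
from decimal import Decimal


def roll_forward_difference(
    opening: Decimal, movements: dict[str, Decimal], gl_closing: Decimal
) -> Decimal:
    """Hypothetical helper: GL closing balance minus the rolled-forward balance."""
    # Assumption: increases to equity are positive, decreases are negative.
    expected_closing = opening + sum(movements.values(), Decimal(0))
    return gl_closing - expected_closing


movements = {
    "Net income": Decimal("150000"),
    "Stock compensation": Decimal("25000"),
    "Treasury stock repurchases": Decimal("-40000"),
}
difference = roll_forward_difference(Decimal("2000000"), movements, Decimal("2135000"))
print(difference)  # 0
```

A non-zero difference points to a movement that is missing from the schedule or posted to equity without support.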

### Close Day 5 (T+5)

- [ ] Post any final adjustments from management review
- [ ] Finalize financial statements (hard close)
- [ ] Lock the period in the ERP/GL system
- [ ] Distribute financial reporting package to stakeholders
- [ ] Update forecasts/projections based on actual results
- [ ] Conduct a close retrospective to identify process improvements
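
The move from soft close to hard close and period lock can be read as a one-way state machine that restricts what may be posted. This sketch assumes a soft-closed period accepts only adjustments from management review and a locked period accepts nothing. The `Period` class is hypothetical and does not model any particular ERP's controls.

```python
from dataclasses import dataclass, field
from enum import IntEnum


class PeriodState(IntEnum):
    OPEN = 0
    SOFT_CLOSED = 1
    LOCKED = 2  # hard close complete and period locked


@dataclass
class Period:
    """Hypothetical model of posting rules across the close."""
    name: str
    state: PeriodState = PeriodState.OPEN
    entries: list[str] = field(default_factory=list)

    def advance(self) -> None:
        # States only move forward; reopening is deliberately not modeled.
        if self.state is PeriodState.LOCKED:
            raise RuntimeError(f"{self.name} is already locked")
        self.state = PeriodState(self.state + 1)

    def post(self, entry_id: str, review_adjustment: bool = False) -> None:
        if self.state is PeriodState.LOCKED:
            raise PermissionError(f"{self.name} is locked")
        # Assumption: after soft close, only review adjustments are accepted.
        if self.state is PeriodState.SOFT_CLOSED and not review_adjustment:
            raise PermissionError(f"{self.name} accepts review adjustments only")
        self.entries.append(entry_id)


period = Period("2024-08")
period.post("JE-001")
period.advance()  # soft close
period.post("JE-002", review_adjustment=True)
period.advance()  # hard close and lock
print(period.state.name, period.entries)  # LOCKED ['JE-001', 'JE-002']
```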

## Task Sequencing and Dependencies

### Dependency Map

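Tasks are grouped into levels by what must complete before they can begin. Levels describe dependency order, not calendar days, and a task can also depend on another task in its own level (for example, AR subledger reconciliation needs the revenue recognition entries):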

```
LEVEL 1 (No dependencies; can start immediately at T+1):
├── Cash receipts/disbursements recording
├── Bank statement retrieval
├── Payroll processing/accrual
├── Fixed asset depreciation run
├── Prepaid amortization
├── AP accrual preparation
└── Intercompany transaction posting

LEVEL 2 (Depends on Level 1 completion):
├── Bank reconciliation (needs: cash entries + bank statement)
├── Revenue recognition (needs: billing/delivery data finalized)
├── AR subledger reconciliation (needs: all revenue/cash entries)
├── AP subledger reconciliation (needs: all AP entries/accruals)
├── FX revaluation (needs: all foreign currency entries posted)
└── Remaining accrual JEs (needs: review of all source data)

LEVEL 3 (Depends on Level 2 completion):
├── All balance sheet reconciliations (needs: all JEs posted)
├── Intercompany reconciliation (needs: both sides posted)
├── Adjusting entries from reconciliations
└── Preliminary trial balance

LEVEL 4 (Depends on Level 3 completion):
├── Tax provision (needs: pre-tax income finalized)
├── Equity roll-forward
├── Consolidation and eliminations
├── Draft financial statements
└── Preliminary flux analysis

LEVEL 5 (Depends on Level 4 completion):
├── Management review
├── Final adjustments
├── Hard close / period lock
├── Financial reporting package
└── Forecast updates
```
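
The map above can be encoded as a graph so that the order is computed rather than maintained by hand. This sketch covers a subset of the tasks and uses the standard library's `graphlib.TopologicalSorter` (Python 3.9+). The task identifiers and the exact edges are assumptions based on the "needs" notes.

```python
from graphlib import TopologicalSorter

# Hypothetical subset of the map: task -> tasks that must complete first.
DEPENDENCIES: dict[str, set[str]] = {
    "cash_entries": set(),
    "bank_statement": set(),
    "ap_accruals": set(),
    "billing_data": set(),
    "bank_rec": {"cash_entries", "bank_statement"},
    "revenue_recognition": {"billing_data"},
    "ar_rec": {"revenue_recognition", "cash_entries"},
    "ap_rec": {"ap_accruals"},
    "balance_sheet_recs": {"bank_rec", "ar_rec", "ap_rec"},
    "tax_provision": {"balance_sheet_recs"},
    "draft_financials": {"tax_provision"},
    "management_review": {"draft_financials"},
    "hard_close": {"management_review"},
}


def waves(deps: dict[str, set[str]]) -> list[list[str]]:
    """Group tasks into waves; tasks in the same wave can run in parallel."""
    sorter = TopologicalSorter(deps)
    sorter.prepare()  # raises CycleError if the dependencies are circular
    result = []
    while sorter.is_active():
        ready = sorter.get_ready()
        result.append(sorted(ready))
        sorter.done(*ready)
    return result


plan = waves(DEPENDENCIES)
print(plan[1])  # ['ap_rec', 'bank_rec', 'revenue_recognition']
print(plan[2])  # ['ar_rec']
```

The result has more waves than the map has levels, because dependencies inside a level (such as draft financials waiting on the tax provision) become separate steps.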

### Critical Path

The critical path is the longest chain of dependent tasks, so it determines the minimum close duration: a delay to any task on it delays the hard close. A typical critical path:

```
Cash/AP/AR entries → Subledger reconciliations → Balance sheet recs →
  Tax provision → Draft financials → Management review → Hard close
```

To shorten the close:
- Automate Level 1 entries (depreciation, prepaid amortization, standard accruals)
- Pre-reconcile accounts during the month (continuous reconciliation)
- Parallel-process independent reconciliations
- Set clear deadlines with consequences for late submissions
- Use standardized templates to reduce reconciliation prep time
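
To see which improvements pay off first, the critical path can be computed as the longest path through the task graph. A minimal sketch, assuming fixed task durations and unlimited staffing; the task names, edges, and hours are hypothetical.

```python
from graphlib import TopologicalSorter
from typing import Optional


def critical_path(deps: dict[str, set[str]], hours: dict[str, int]) -> tuple[int, list[str]]:
    """Return (minimum total hours, tasks on the longest path)."""
    finish: dict[str, int] = {}
    gated_by: dict[str, Optional[str]] = {}
    for task in TopologicalSorter(deps).static_order():
        # A task starts when its latest-finishing prerequisite is done.
        gate = max(deps.get(task, set()), key=finish.__getitem__, default=None)
        gated_by[task] = gate
        finish[task] = hours[task] + (finish[gate] if gate is not None else 0)

    # Walk back from the last task to finish along the gating prerequisites.
    last = max(finish, key=finish.__getitem__)
    path: list[str] = []
    step: Optional[str] = last
    while step is not None:
        path.append(step)
        step = gated_by[step]
    return finish[last], path[::-1]


# Hypothetical graph and durations in working hours.
deps = {
    "subledger_recs": {"entries"},
    "bs_recs": {"subledger_recs", "depreciation"},
    "tax": {"bs_recs"},
    "equity": {"bs_recs"},
    "draft": {"tax", "equity"},
    "review": {"draft"},
    "hard_close": {"review"},
}
hours = {
    "entries": 8, "depreciation": 2, "subledger_recs": 8, "bs_recs": 8,
    "tax": 4, "equity": 2, "draft": 4, "review": 4, "hard_close": 2,
}

total, path = critical_path(deps, hours)
print(total)  # 38
print(critical_path(deps, {**hours, "tax": 1})[0])  # 36
```

Cutting three hours from the tax provision saves only two, because the equity roll-forward then becomes the gating task. The model ignores staffing, so automating an off-path task can still help in practice by freeing people for critical work.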

## Status Tracking and Reporting

### Close Status Dashboard

Track each close task with the following attributes:

| Task | Owner | Deadline | Status | Blocker | Notes |
|------|-------|----------|--------|---------|-------|
| [Task name] | [Person/role] | [Day T+N] | Not Started / In Progress / At Risk / Blocked / Complete | [If blocked, what's blocking it] | [Any notes] |

### Status Definitions

- **Not Started:** Task has not yet begun (may be waiting on dependencies)
- **In Progress:** Task is actively being worked on
- **Complete:** Task is finished and has been reviewed/approved
- **Blocked:** Task cannot proceed due to a dependency, missing data, or issue
- **At Risk:** Task is in progress but may not meet its deadline
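
Deriving the status from underlying facts keeps the dashboard consistent with these definitions. This sketch assumes deadlines and forecasts are stored as the N in T+N, and that a task is At Risk when its forecast finish is later than its deadline. The field names and the precedence order are hypothetical.

```python
from dataclasses import dataclass
from enum import Enum


class Status(Enum):
    NOT_STARTED = "Not Started"
    IN_PROGRESS = "In Progress"
    AT_RISK = "At Risk"
    BLOCKED = "Blocked"
    COMPLETE = "Complete"


@dataclass
class CloseTask:
    """Hypothetical dashboard record; days are the N in T+N."""
    name: str
    owner: str
    deadline: int
    forecast_finish: int
    started: bool = False
    approved: bool = False  # finished and reviewed/approved
    blocker: str = ""
    notes: str = ""

    @property
    def status(self) -> Status:
        # Assumed precedence: Complete, Blocked, Not Started, At Risk, In Progress.
        if self.approved:
            return Status.COMPLETE
        if self.blocker:
            return Status.BLOCKED
        if not self.started:
            return Status.NOT_STARTED
        if self.forecast_finish > self.deadline:
            return Status.AT_RISK
        return Status.IN_PROGRESS

    def row(self) -> str:
        # Same column order as the dashboard table.
        cells = [self.name, self.owner, f"T+{self.deadline}",
                 self.status.value, self.blocker, self.notes]
        return "| " + " | ".join(cells) + " |"


task = CloseTask("AR reconciliation", "AR lead", deadline=2, forecast_finish=3, started=True)
print(task.status.value)  # At Risk
```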

### Daily Close Status Meeting (Recommended)

During the close period, hold a brief (15-minute) daily standup:

1. **Review status board:** Walk through open tasks and flag any that are behind
2. **Identify blockers:** Surface any issues preventing task completion
3. **Reassign or escalate:** Adjust ownership or escalate blockers so they are resolved quickly
4. **Update timeline:** If any tasks are at risk, assess impact on overall close timeline
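
Assessing the impact of an at-risk task (step 4) starts with listing everything downstream of it. A minimal sketch using a breadth-first walk over the dependency graph; the task names and edges are hypothetical.

```python
from collections import defaultdict, deque


def downstream(deps: dict[str, set[str]], at_risk: str) -> set[str]:
    """Hypothetical helper: every task that directly or indirectly waits on `at_risk`."""
    # Invert "task -> prerequisites" into "task -> tasks that wait on it".
    dependents: defaultdict[str, set[str]] = defaultdict(set)
    for task, prerequisites in deps.items():
        for prerequisite in prerequisites:
            dependents[prerequisite].add(task)

    affected: set[str] = set()
    queue = deque([at_risk])
    while queue:
        for task in dependents[queue.popleft()]:
            if task not in affected:
                affected.add(task)
                queue.append(task)
    return affected


# Hypothetical edges for illustration.
deps = {
    "ap_rec": {"ap_accruals"},
    "bank_rec": {"cash_entries"},
    "bs_recs": {"ap_rec", "bank_rec"},
    "hard_close": {"bs_recs"},
}
print(sorted(downstream(deps, "ap_accruals")))  # ['ap_rec', 'bs_recs', 'hard_close']
```

This lists the tasks exposed to a slip. Whether the close date actually moves depends on how much slack those tasks have.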

### Close Metrics to Track Over Time

| Metric | Definition | Target |
|--------|-----------|--------|
| Close duration | Business days from period end to hard close | Reduce over time |
| # of adjusting entries after soft close | Entries posted during management review | Minimize |
| # of late tasks | Tasks completed after their deadline | Zero |
| # of reconciliation exceptions | Reconciling items requiring investigation | Reduce over time |
| # of restatements / corrections | Errors found after close | Zero |
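
The first three metrics can be computed directly from dates. This sketch assumes a Monday-Friday work week and counts close duration so that a hard close on T+5 gives 5. The helper names and sample data are hypothetical.

```python
from datetime import date, datetime, timedelta


def close_duration(period_end: date, hard_close: date, holidays: set[date]) -> int:
    """Business days after period end, up to and including the hard close date."""
    span = (hard_close - period_end).days
    days = (period_end + timedelta(days=n) for n in range(1, span + 1))
    # Assumption: Monday-Friday work week plus an explicit holiday list.
    return sum(1 for d in days if d.weekday() < 5 and d not in holidays)


def entries_after_soft_close(posted_at: list[datetime], soft_close: datetime) -> int:
    return sum(1 for t in posted_at if t > soft_close)


def late_tasks(tasks: list[tuple[date, date]]) -> int:
    """Each tuple is (deadline, completion date)."""
    return sum(1 for deadline, completed in tasks if completed > deadline)


metrics = {
    "close_duration": close_duration(date(2024, 5, 31), date(2024, 6, 7), set()),
    "adjustments_after_soft_close": entries_after_soft_close(
        [datetime(2024, 6, 5, 16), datetime(2024, 6, 6, 15), datetime(2024, 6, 7, 9)],
        soft_close=datetime(2024, 6, 6, 12),
    ),
    "late_tasks": late_tasks(
        [(date(2024, 6, 3), date(2024, 6, 3)), (date(2024, 6, 4), date(2024, 6, 5))]
    ),
}
print(list(metrics.values()))  # [5, 2, 1]
```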

## Common Close Activities by Day

### Typical 5-Day Close Calendar

| Day | Key Activities | Responsible |
|-----|---------------|-------------|
| **T+1** | Cash entries, payroll, AP accruals, depreciation, prepaid amortization, intercompany posting, bank reconciliation | Staff accountants, payroll |
| **T+2** | Revenue recognition, remaining accruals, subledger reconciliations (AR, AP, fixed assets), FX revaluation | Revenue accountant, AP/AR, treasury |
| **T+3** | Balance sheet reconciliations, intercompany reconciliation, eliminations, preliminary trial balance, preliminary flux | Accounting team, consolidation |
| **T+4** | Tax provision, equity roll-forward, draft financial statements, detailed flux analysis, management review | Tax, controller, FP&A |
| **T+5** | Final adjustments, hard close, period lock, reporting package distribution, forecast update, retrospective | Controller, FP&A, finance leadership |

### Accelerated Close (3-Day Target)

For organizations targeting a faster close:

| Day | Key Activities |
|-----|---------------|
| **T+1** | All JEs posted (automated + manual), all subledger reconciliations, bank reconciliation, intercompany reconciliation, preliminary trial balance |
| **T+2** | All balance sheet reconciliations, tax provision, consolidation, draft financial statements, flux analysis, management review |
| **T+3** | Final adjustments, hard close, reporting package, forecast update |

**Prerequisites for a 3-day close:**
- Automated recurring journal entries (depreciation, amortization, standard accruals)
- Continuous reconciliation during the month (not all at month-end)
- Automated intercompany elimination
- Pre-close activities completed before month-end (cut-off, accrual estimates)
- Empowered team with clear ownership and minimal handoffs
- Real-time or near-real-time sub-system integration
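
Automated recurring entries generally come down to templates that generate balanced journal lines for each period in which they are active. A minimal sketch, assuming fixed amounts and `YYYY-MM` period labels; the template fields, accounts, and amounts are hypothetical, and posting to an ERP is not shown.

```python
from dataclasses import dataclass
from decimal import Decimal


@dataclass(frozen=True)
class RecurringTemplate:
    """Hypothetical template for a fixed-amount, two-line recurring entry."""
    debit_account: str
    credit_account: str
    amount: Decimal
    first_period: str  # "YYYY-MM", inclusive
    last_period: str   # "YYYY-MM", inclusive


def journal_lines(period: str, templates: list[RecurringTemplate]) -> list[tuple[str, Decimal]]:
    """Return (account, amount) lines; debits are positive, credits negative."""
    lines: list[tuple[str, Decimal]] = []
    for t in templates:
        # Zero-padded YYYY-MM strings sort in chronological order.
        if t.first_period <= period <= t.last_period:
            lines.append((t.debit_account, t.amount))
            lines.append((t.credit_account, -t.amount))
    return lines


templates = [
    RecurringTemplate("Depreciation expense", "Accumulated depreciation",
                      Decimal("2500.00"), "2024-01", "2026-12"),
    RecurringTemplate("Insurance expense", "Prepaid insurance",
                      Decimal("400.00"), "2024-01", "2024-06"),
]
lines = journal_lines("2024-08", templates)
print(len(lines))  # 2
```

The end period matters: the insurance template stops on its own once the prepaid is fully amortized.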

## Close Process Improvement

### Common Bottlenecks and Solutions

| Bottleneck | Root Cause | Solution |
|-----------|-----------|---------|
| Late AP accruals | Waiting for department spend confirmation | Implement continuous accrual estimation; set cut-off deadlines |
| Manual journal entries | Recurring entries prepared manually each month | Automate standard recurring entries in the ERP |
| Slow reconciliations | Starting from scratch each month | Implement continuous/rolling reconciliation |
| Intercompany delays | Waiting for counterparty confirmation | Automate intercompany matching; set stricter deadlines |
| Management review changes | Large adjustments found during review | Strengthen the preliminary review; empower the team to catch issues earlier |
| Missing supporting documents | Scrambling for documentation at close | Maintain documentation throughout the month |
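
Automated intercompany matching can start at the balance level: what two entities record against each other should net to zero. This sketch assumes both sides are already in a common currency, with receivables positive and payables negative. The entity codes, amounts, and tolerance are hypothetical.

```python
from collections import defaultdict
from decimal import Decimal


def intercompany_breaks(
    balances: dict[tuple[str, str], Decimal], tolerance: Decimal
) -> dict[tuple[str, ...], Decimal]:
    """Hypothetical helper: entity pairs whose balances do not net to zero.

    Keys of `balances` are (entity, counterparty).
    """
    net: defaultdict[tuple[str, ...], Decimal] = defaultdict(Decimal)
    for (entity, counterparty), amount in balances.items():
        # Sorting maps (A, B) and (B, A) to the same pair.
        net[tuple(sorted((entity, counterparty)))] += amount
    # A side that was never posted shows up as a break for the full amount.
    return {pair: diff for pair, diff in net.items() if abs(diff) > tolerance}


# Assumption: common currency, receivables positive, payables negative.
balances = {
    ("US", "UK"): Decimal("5000.00"),
    ("UK", "US"): Decimal("-5000.00"),
    ("US", "DE"): Decimal("1200.00"),
    ("DE", "US"): Decimal("-1000.00"),
}
breaks = intercompany_breaks(balances, tolerance=Decimal("1.00"))
print(breaks)  # {('DE', 'US'): Decimal('200.00')}
```

Balance-level netting can hide offsetting errors, so transaction-level matching is usually the next step.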

### Close Retrospective Questions

After each close, ask:
1. What went well this close that we should continue?
2. What took longer than expected and why?
3. What blockers did we encounter and how can we prevent them?
4. Were there any surprises in the financial results we should have caught earlier?
5. What can we automate or streamline for next month?
