---
name: financial-statements
description: Generate financial statements (income statement, balance sheet, cash flow) with period-over-period comparison and variance analysis. Use when preparing a monthly or quarterly P&L, flagging material variances while closing the books, comparing actuals to budget, building a financial summary for leadership review, or looking up GAAP presentation requirements and period-end adjustments.
argument-hint: "<frequency> <period>"
---

# /financial-statements

> If you see unfamiliar placeholders or need to check which tools are connected, see [CONNECTORS.md](../../CONNECTORS.md).

**Important**: This command assists with financial statement workflows but does not provide financial advice. All statements should be reviewed by qualified financial professionals before use in reporting or filings.

Generate financial statements with period-over-period comparison and variance analysis. The workflow below walks through income statement generation. Supporting reference material follows it: GAAP presentation requirements (ASC 220/210/230), balance sheet and cash flow statement reference formats, and common period-end adjustments.

## Usage

```
/financial-statements <period-type> <period>
```

### Arguments

- `period-type` — The reporting period type:
  - `monthly` — Single month P&L with prior month and prior year month comparison
  - `quarterly` — Quarter P&L with prior quarter and prior year quarter comparison
  - `annual` — Full year P&L with prior year comparison
  - `ytd` — Year-to-date P&L with prior year YTD comparison
- `period` — The period to report (e.g., `2024-12`, `2024-Q4`, `2024`)
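
A minimal sketch of how these arguments could map to comparison periods. The helper name `comparison_periods` is hypothetical.

```python
def comparison_periods(period_type: str, period: str) -> list[str]:
    """Return the comparison periods for a report (hypothetical helper)."""
    year = int(period[:4])
    if period_type == "monthly":  # period looks like "2024-12"
        month = int(period[5:])
        # January rolls back to December of the previous year.
        prior = f"{year - 1}-12" if month == 1 else f"{year}-{month - 1:02d}"
        return [prior, f"{year - 1}-{month:02d}"]
    if period_type == "quarterly":  # period looks like "2024-Q4"
        quarter = int(period[6:])
        # Q1 rolls back to Q4 of the previous year.
        prior = f"{year - 1}-Q4" if quarter == 1 else f"{year}-Q{quarter - 1}"
        return [prior, f"{year - 1}-Q{quarter}"]
    if period_type == "annual":  # period looks like "2024"
        return [str(year - 1)]
    if period_type == "ytd":
        # Prior year YTD: the same period one year earlier.
        return [f"{year - 1}{period[4:]}"]
    raise ValueError(f"unknown period type: {period_type}")


print(comparison_periods("monthly", "2024-12"))    # ['2024-11', '2023-12']
print(comparison_periods("quarterly", "2024-Q1"))  # ['2023-Q4', '2023-Q1']
```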

## Workflow

### 1. Gather Financial Data

If ~~erp or ~~data warehouse is connected:
- Pull trial balance or income statement data for the specified period
- Pull comparison period data (prior period, prior year, budget/forecast)
- Pull account hierarchy and groupings for presentation

If no data source is connected:
> Connect ~~erp or ~~data warehouse to pull financial data automatically. You can also paste trial balance data, upload a spreadsheet, or provide income statement data for analysis.

Prompt the user to provide:
- Current period revenue and expense data (by account or category)
- Comparison period data (prior period, prior year, and/or budget)
- Any known adjustments or reclassifications
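
As a rough sketch, pasted trial balance data can be rolled up to presentation lines with an account hierarchy. The CSV columns, account numbers, amounts, and the `roll_up` helper are all hypothetical, and the sketch assumes the input contains only P&L accounts.

```python
import csv
import io
from collections import defaultdict
from decimal import Decimal

# Hypothetical hierarchy: account -> (presentation line, normal balance side).
HIERARCHY = {
    "4000": ("Product revenue", "credit"),
    "4100": ("Service revenue", "credit"),
    "5000": ("Cost of revenue", "debit"),
    "6100": ("Research & development", "debit"),
    "6110": ("Research & development", "debit"),
}


def roll_up(trial_balance_csv: str) -> dict[str, Decimal]:
    """Sum accounts into lines, positive when on their normal balance side."""
    totals = defaultdict(Decimal)
    for row in csv.DictReader(io.StringIO(trial_balance_csv)):
        if row["account"] not in HIERARCHY:
            # Fail loudly so unmapped accounts are not dropped from the P&L.
            raise ValueError(f"unmapped account: {row['account']}")
        line, normal_side = HIERARCHY[row["account"]]
        net_debit = Decimal(row["debit"]) - Decimal(row["credit"])
        totals[line] += net_debit if normal_side == "debit" else -net_debit
    return dict(totals)


# Hypothetical pasted data (assumed columns: account, debit, credit).
SAMPLE = """account,debit,credit
4000,20,900
4100,0,300
5000,450,0
6100,200,0
6110,50,0
"""
lines = roll_up(SAMPLE)
print(lines["Product revenue"], lines["Research & development"])  # 880 250
```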

### 2. Generate Income Statement

Present in standard multi-column format:

```
INCOME STATEMENT
Period: [Period description]
(in thousands, unless otherwise noted)

                              Current    Prior      Variance   Variance   Budget    Budget
                              Period     Period     ($)        (%)        Amount    Var ($)
                              --------   --------   --------   --------   --------  --------
REVENUE
  Product revenue             $XX,XXX    $XX,XXX    $X,XXX     X.X%       $XX,XXX   $X,XXX
  Service revenue             $XX,XXX    $XX,XXX    $X,XXX     X.X%       $XX,XXX   $X,XXX
  Other revenue               $XX,XXX    $XX,XXX    $X,XXX     X.X%       $XX,XXX   $X,XXX
                              --------   --------   --------              --------  --------
TOTAL REVENUE                 $XX,XXX    $XX,XXX    $X,XXX     X.X%       $XX,XXX   $X,XXX

COST OF REVENUE
  [Cost items]                $XX,XXX    $XX,XXX    $X,XXX     X.X%       $XX,XXX   $X,XXX
                              --------   --------   --------              --------  --------
GROSS PROFIT                  $XX,XXX    $XX,XXX    $X,XXX     X.X%       $XX,XXX   $X,XXX
  Gross Margin                XX.X%      XX.X%

OPERATING EXPENSES
  Research & development      $XX,XXX    $XX,XXX    $X,XXX     X.X%       $XX,XXX   $X,XXX
  Sales & marketing           $XX,XXX    $XX,XXX    $X,XXX     X.X%       $XX,XXX   $X,XXX
  General & administrative    $XX,XXX    $XX,XXX    $X,XXX     X.X%       $XX,XXX   $X,XXX
                              --------   --------   --------              --------  --------
TOTAL OPERATING EXPENSES      $XX,XXX    $XX,XXX    $X,XXX     X.X%       $XX,XXX   $X,XXX

OPERATING INCOME (LOSS)       $XX,XXX    $XX,XXX    $X,XXX     X.X%       $XX,XXX   $X,XXX
  Operating Margin            XX.X%      XX.X%

OTHER INCOME (EXPENSE)
  Interest income             $XX,XXX    $XX,XXX    $X,XXX     X.X%
  Interest expense           ($XX,XXX)  ($XX,XXX)   $X,XXX     X.X%
  Other, net                  $XX,XXX    $XX,XXX    $X,XXX     X.X%
                              --------   --------   --------
TOTAL OTHER INCOME (EXPENSE)  $XX,XXX    $XX,XXX    $X,XXX     X.X%

INCOME BEFORE TAXES           $XX,XXX    $XX,XXX    $X,XXX     X.X%
  Income tax expense          $XX,XXX    $XX,XXX    $X,XXX     X.X%
                              --------   --------   --------

NET INCOME (LOSS)             $XX,XXX    $XX,XXX    $X,XXX     X.X%       $XX,XXX   $X,XXX
  Net Margin                  XX.X%      XX.X%
```
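
The subtotals in this layout can be sketched as follows for a single column. The function name and amounts are hypothetical. The sign convention is an assumption based on the template: costs, operating expenses, and tax are positive, while other income (expense) items carry their own sign.

```python
def income_statement(
    revenue: dict[str, int],
    cost_of_revenue: int,
    opex: dict[str, int],
    other: dict[str, int],
    tax: int,
) -> dict[str, int]:
    """Compute the template's subtotals for one period (hypothetical helper)."""
    total_revenue = sum(revenue.values())
    gross_profit = total_revenue - cost_of_revenue
    total_opex = sum(opex.values())
    operating_income = gross_profit - total_opex
    # Assumption: other items are signed, so interest expense is negative.
    total_other = sum(other.values())
    pretax_income = operating_income + total_other
    return {
        "Total revenue": total_revenue,
        "Gross profit": gross_profit,
        "Total operating expenses": total_opex,
        "Operating income": operating_income,
        "Total other income (expense)": total_other,
        "Income before taxes": pretax_income,
        "Net income": pretax_income - tax,
    }


# Hypothetical amounts, in thousands.
statement = income_statement(
    revenue={"Product": 800, "Service": 180, "Other": 20},
    cost_of_revenue=400,
    opex={"R&D": 200, "S&M": 150, "G&A": 100},
    other={"Interest income": 10, "Interest expense": -30, "Other, net": 5},
    tax=35,
)
print(statement["Operating income"], statement["Net income"])  # 150 100
```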

### 3. Variance Analysis

Calculate variances, flag the ones that exceed materiality thresholds, and explain what drove them.

#### Variance Calculation

For each line item, calculate:
- **Dollar variance:** Current period - Prior period (or current period - budget)
- **Percentage variance:** (Current - Prior) / |Prior| x 100
- **Basis point change:** For margins and ratios, express change in basis points (1 bp = 0.01%)
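
A minimal sketch of these three calculations. The function names and inputs are hypothetical, and returning `None` for a zero comparison value is an assumed convention.

```python
from typing import Optional


def dollar_variance(current: float, comparison: float) -> float:
    """Comparison can be the prior period or the budget."""
    return current - comparison


def pct_variance(current: float, comparison: float) -> Optional[float]:
    """Divide by the absolute value so the sign follows the dollar variance."""
    if comparison == 0:
        return None  # Assumed convention for an undefined percentage.
    return (current - comparison) / abs(comparison) * 100


def bp_change(current_pct: float, prior_pct: float) -> float:
    """Inputs are percentages; one percentage point is 100 basis points."""
    return (current_pct - prior_pct) * 100


print(dollar_variance(1250, 1000))  # 250
print(pct_variance(1250, 1000))     # 25.0
print(pct_variance(-50, -200))      # 75.0
print(bp_change(62.5, 60.0))        # 250.0
```

The third call shows why the denominator is an absolute value: a loss narrowing from 200 to 50 is reported as +75%, whereas dividing by the signed prior value would give -75%.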

#### Materiality Thresholds

Define what constitutes a "material" variance requiring investigation. Common approaches:

- **Fixed dollar threshold:** Variances exceeding a set dollar amount (e.g., $50K, $100K)
- **Percentage threshold:** Variances exceeding a set percentage (e.g., 10%, 15%)
- **Combined:** Variances exceeding either the dollar or the percentage threshold
- **Scaled:** Different thresholds for different line items based on their size and volatility

*Example thresholds (adjust for your organization):*

| Line Item Size | Dollar Threshold | Percentage Threshold |
|---------------|-----------------|---------------------|
| > $10M        | $500K           | 5%                  |
| $1M - $10M    | $100K           | 10%                 |
| < $1M         | $50K            | 15%                 |
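
One way to apply the example table is to pair scaled tiers with the combined (either threshold) test. This is a sketch with hypothetical helper names. It assumes line item size is the absolute prior period amount and that only the dollar test applies when the prior amount is zero.

```python
def thresholds(size: float) -> tuple[float, float]:
    """Return (dollar, percent) limits from the example table."""
    if size > 10_000_000:
        return 500_000, 5.0
    if size >= 1_000_000:
        return 100_000, 10.0
    return 50_000, 15.0


def is_material(current: float, prior: float) -> bool:
    """Flag a variance when either limit for its tier is exceeded."""
    # Assumption: the tier is chosen from the prior period amount.
    dollar_limit, pct_limit = thresholds(abs(prior))
    variance = abs(current - prior)
    if variance > dollar_limit:
        return True
    if prior == 0:
        return False  # Assumption: no percentage test without a base amount.
    return variance / abs(prior) * 100 > pct_limit


print(is_material(12_600_000, 12_000_000))  # True: $600K exceeds $500K
print(is_material(2_050_000, 2_000_000))    # False: $50K and 2.5%
print(is_material(240_000, 200_000))        # True: 20% exceeds 15%
```

With these example numbers and the either-threshold test, the percentage limit only changes the result for items below roughly $333K. In the two larger tiers, any variance over the percentage limit is already over the dollar limit.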

#### Variance Decomposition

Break down total variance into component drivers:

- **Volume/quantity effect:** Change in volume, valued at prior period rates
- **Rate/price effect:** Change in rate/price, applied to current period volume
- **Mix effect:** Shift in composition between items with different rates/margins
- **New/discontinued items:** Items present in one period but not the other
- **One-time/non-recurring items:** Items that are not expected to repeat
- **Timing effect:** Items shifting between periods (not a true change in run rate)
- **Currency effect:** Impact of FX rate changes on translated results
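
The first four drivers can be sketched as a price-volume-mix bridge. The split below (volume at the prior average price, mix as the change in unit share at prior prices) is one common convention and an assumption here. The function name and product data are hypothetical, and one-time, timing, and currency effects are assumed to be removed beforehand.

```python
Sales = dict[str, tuple[int, float]]  # item -> (quantity, unit price)


def decompose(prior: Sales, current: Sales) -> dict[str, float]:
    """Split the revenue variance into drivers that sum to the total."""
    common = prior.keys() & current.keys()  # Assumes at least one shared item.
    q0 = sum(prior[i][0] for i in common)
    q1 = sum(current[i][0] for i in common)
    avg_price0 = sum(prior[i][0] * prior[i][1] for i in common) / q0

    # Volume: change in total units at the prior average price.
    volume = (q1 - q0) * avg_price0
    # Mix: change in each item's unit share, at current total units and prior price.
    mix = sum(
        (current[i][0] / q1 - prior[i][0] / q0) * q1 * prior[i][1] for i in common
    )
    # Rate: change in price at current quantity.
    rate = sum((current[i][1] - prior[i][1]) * current[i][0] for i in common)
    # Items present in only one period are kept out of the three effects above.
    added = sum(q * p for i, (q, p) in current.items() if i not in common)
    dropped = sum(q * p for i, (q, p) in prior.items() if i not in common)
    return {
        "volume": volume,
        "mix": mix,
        "rate": rate,
        "new_discontinued": added - dropped,
    }


# Hypothetical data: revenue moves from 3,000 to 4,040.
prior = {"A": (100, 10.0), "B": (100, 20.0)}
current = {"A": (90, 11.0), "B": (150, 20.0), "C": (10, 5.0)}
bridge = decompose(prior, current)
print(bridge)
# {'volume': 600.0, 'mix': 300.0, 'rate': 90.0, 'new_discontinued': 50.0}
```

The four drivers add up to the total variance of 1,040, which is a useful check on any decomposition.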

#### Investigation and Narrative

For each material variance:
1. Quantify the variance ($ and %)
2. Identify whether it is favorable (increases income) or unfavorable (decreases income)
3. Decompose into drivers using the categories above
4. Provide a narrative explanation of the business reason
5. Assess whether the variance is temporary or represents a trend change
6. Note any actions required (further investigation, forecast update, process change)
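
Step 2 depends on the type of line, not just the sign of the variance. A minimal sketch, assuming expenses are stored as positive amounts; the `direction` helper and the `income`/`expense` labels are hypothetical.

```python
def direction(line_type: str, current: float, prior: float) -> str:
    """Label a variance by its effect on profit (hypothetical helper)."""
    if line_type not in ("income", "expense"):
        raise ValueError(f"unknown line type: {line_type}")
    change = current - prior
    if change == 0:
        return "Neutral"
    # Assumption: expenses are positive, so a decrease in expense lifts profit.
    lifts_profit = change > 0 if line_type == "income" else change < 0
    return "Fav." if lifts_profit else "Unfav."


print(direction("income", 1100, 1000))  # Fav.
print(direction("expense", 550, 500))   # Unfav.
```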

### 4. Key Metrics Summary

```
KEY METRICS
                              Current    Prior      Change
Revenue growth (%)                                  X.X%
Gross margin (%)              XX.X%      XX.X%      X.X pp
Operating margin (%)          XX.X%      XX.X%      X.X pp
Net margin (%)                XX.X%      XX.X%      X.X pp
OpEx as % of revenue          XX.X%      XX.X%      X.X pp
Effective tax rate (%)        XX.X%      XX.X%      X.X pp
```
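
A sketch of how these metrics could be computed, with changes in percentage points (pp). The dictionary keys and amounts are hypothetical, and the sketch assumes revenue and pre-tax income are non-zero.

```python
def key_metrics(p: dict[str, float]) -> dict[str, float]:
    """Ratios as percentages; assumes non-zero revenue and pre-tax income."""
    revenue = p["revenue"]
    return {
        "Gross margin (%)": 100 * p["gross_profit"] / revenue,
        "Operating margin (%)": 100 * p["operating_income"] / revenue,
        "Net margin (%)": 100 * p["net_income"] / revenue,
        "OpEx as % of revenue": 100 * p["opex"] / revenue,
        # The tax rate is measured against pre-tax income, not revenue.
        "Effective tax rate (%)": 100 * p["tax"] / p["pretax_income"],
    }


# Hypothetical amounts, in thousands.
current = {"revenue": 1000, "gross_profit": 620, "opex": 450,
           "operating_income": 170, "pretax_income": 160, "tax": 40,
           "net_income": 120}
prior = {"revenue": 800, "gross_profit": 480, "opex": 380,
         "operating_income": 100, "pretax_income": 100, "tax": 20,
         "net_income": 80}

growth = 100 * (current["revenue"] - prior["revenue"]) / prior["revenue"]
now, before = key_metrics(current), key_metrics(prior)
changes = {name: now[name] - before[name] for name in now}

print(f"{'Revenue growth (%)':<26}{growth:>24.1f}%")
for name, change in changes.items():
    print(f"{name:<26}{now[name]:>7.1f}%{before[name]:>7.1f}%{change:>+8.1f} pp")
```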

### 5. Material Variance Summary

List all material variances requiring investigation:

| Line Item | Variance ($) | Variance (%) | Direction | Preliminary Driver | Action |
|-----------|-------------|-------------|-----------|-------------------|--------|
| [Item]    | $X,XXX      | X.X%        | Unfav.    | [If known]        | Investigate |
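
As an illustration, the table could be rendered from already-flagged variances like this. The helper names, field names, and sample rows are hypothetical; sorting by absolute dollar size and showing negatives in parentheses are assumed presentation choices.

```python
def fmt_dollars(amount: float) -> str:
    """Assumed convention: negative amounts appear in parentheses."""
    return f"(${-amount:,.0f})" if amount < 0 else f"${amount:,.0f}"


def summary_table(variances: list[dict]) -> str:
    """Render flagged variances as a Markdown table, largest first."""
    rows = [
        "| Line Item | Variance ($) | Variance (%) | Direction "
        "| Preliminary Driver | Action |",
        "|---|---|---|---|---|---|",
    ]
    for v in sorted(variances, key=lambda v: abs(v["dollars"]), reverse=True):
        driver = v.get("driver", "Unknown")  # Driver is optional at this stage.
        rows.append(
            f"| {v['item']} | {fmt_dollars(v['dollars'])} | {v['pct']:.1f}% "
            f"| {v['direction']} | {driver} | Investigate |"
        )
    return "\n".join(rows)


# Hypothetical flagged variances.
table = summary_table([
    {"item": "Sales & marketing", "dollars": 120_000, "pct": 12.0,
     "direction": "Unfav."},
    {"item": "Product revenue", "dollars": -600_000, "pct": -5.0,
     "direction": "Unfav.", "driver": "Volume"},
])
print(table)
```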

### 6. Output

Provide:
1. Formatted income statement with comparisons
2. Key metrics summary
3. Material variance listing with investigation flags
4. Suggested follow-up questions for unexplained variances
5. An offer to drill into any specific variance with `/flux`

## GAAP Presentation Requirements

### Income Statement (ASC 220 / IAS 1)

- Present all items of income and expense recognized in a period
- Classify expenses either by nature (materials, labor, depreciation) or by function (COGS, R&D, S&M, G&A) — function is more common for US companies
- If classified by function, disclose depreciation, amortization, and employee benefit costs by nature in the notes
- Present operating and non-operating items separately
- Show income tax expense as a separate line
- Do not label any item as extraordinary; neither US GAAP nor IFRS permits that classification
- Present discontinued operations separately, net of tax

**Common presentation considerations:**

- **Revenue disaggregation:** ASC 606 requires disaggregation of revenue into categories that depict how the nature, amount, timing, and uncertainty of revenue are affected by economic factors
- **Stock-based compensation:** Classify within the functional expense categories (R&D, S&M, G&A) with total SBC disclosed in notes
- **Restructuring charges:** Present separately if material, or include in operating expenses with note disclosure
- **Non-GAAP adjustments:** If presenting non-GAAP measures (common in earnings releases), clearly label and reconcile to GAAP

### Balance Sheet (ASC 210 / IAS 1)

- Distinguish between current and non-current assets and liabilities
- Current: expected to be realized, consumed, or settled within 12 months (or the operating cycle if longer)
- Present assets in order of liquidity (most liquid first) — standard US practice
- Accounts receivable shown net of allowance for credit losses (ASC 326)
- Property and equipment shown net of accumulated depreciation
- Goodwill is not amortized — tested for impairment annually (ASC 350)
- Leases: recognize right-of-use assets and lease liabilities for operating and finance leases (ASC 842)

### Cash Flow Statement (ASC 230 / IAS 7)

- Indirect method is most common (start with net income, adjust for non-cash items)
- Direct method is permitted but rarely used (US GAAP also requires a reconciliation of net income to operating cash flow)
- Interest paid and income taxes paid must be disclosed (either on the face or in notes)
- Non-cash investing and financing activities must be disclosed separately (e.g., assets acquired under leases, stock issued for acquisitions)
- Cash equivalents: short-term, highly liquid investments with original maturities of 3 months or less
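
Under ASC 230, original maturity is measured from the date the entity acquires the investment. The sketch below covers only that maturity test, not the liquidity or risk criteria; the helper names and dates are hypothetical, and counting three calendar months is an assumption.

```python
import calendar
from datetime import date


def add_months(start: date, months: int) -> date:
    """Shift a date by whole months, clamping to the last day of the month."""
    index = start.month - 1 + months
    year, month = start.year + index // 12, index % 12 + 1
    last_day = calendar.monthrange(year, month)[1]
    return date(year, month, min(start.day, last_day))


def meets_maturity_test(purchased: date, matures: date) -> bool:
    """Assumption: '3 months or less' means three calendar months."""
    return matures <= add_months(purchased, 3)


# The same note, bought at two different (hypothetical) dates.
maturity = date(2025, 2, 15)
print(meets_maturity_test(date(2024, 11, 15), maturity))  # True
print(meets_maturity_test(date(2022, 2, 15), maturity))   # False
```

The note bought in 2022 does not become a cash equivalent as its remaining term falls below three months.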

## Balance Sheet Reference Format

```
ASSETS
Current Assets
  Cash and cash equivalents
  Short-term investments
  Accounts receivable, net
  Inventory
  Prepaid expenses and other current assets
Total Current Assets

Non-Current Assets
  Property and equipment, net
  Operating lease right-of-use assets
  Goodwill
  Intangible assets, net
  Long-term investments
  Other non-current assets
Total Non-Current Assets

TOTAL ASSETS

LIABILITIES AND STOCKHOLDERS' EQUITY
Current Liabilities
  Accounts payable
  Accrued liabilities
  Deferred revenue, current portion
  Current portion of long-term debt
  Operating lease liabilities, current portion
  Other current liabilities
Total Current Liabilities

Non-Current Liabilities
  Long-term debt
  Deferred revenue, non-current
  Operating lease liabilities, non-current
  Other non-current liabilities
Total Non-Current Liabilities

Total Liabilities

Stockholders' Equity
  Common stock
  Additional paid-in capital
  Retained earnings (accumulated deficit)
  Accumulated other comprehensive income (loss)
  Treasury stock
Total Stockholders' Equity

TOTAL LIABILITIES AND STOCKHOLDERS' EQUITY
```
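
Total assets must equal total liabilities and stockholders' equity. A minimal tie-out sketch with hypothetical balances and helper name, assuming amounts that reduce equity (such as treasury stock) are stored as negatives.

```python
def out_of_balance(
    assets: dict[str, int], liabilities: dict[str, int], equity: dict[str, int]
) -> int:
    """Return assets minus (liabilities + equity); zero means it balances."""
    return sum(assets.values()) - (sum(liabilities.values()) + sum(equity.values()))


# Hypothetical balances, in thousands.
assets = {
    "Cash and cash equivalents": 500,
    "Accounts receivable, net": 300,
    "Inventory": 200,
    "Property and equipment, net": 900,
    "Goodwill": 100,
}
liabilities = {
    "Accounts payable": 250,
    "Current portion of long-term debt": 150,
    "Long-term debt": 600,
}
equity = {
    "Common stock": 10,
    "Additional paid-in capital": 700,
    "Retained earnings": 400,
    "Accumulated other comprehensive income (loss)": -10,
    "Treasury stock": -100,  # Assumption: contra-equity is stored as negative.
}
print(out_of_balance(assets, liabilities, equity))  # 0
```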

## Cash Flow Statement Reference Format (Indirect Method)

```
CASH FLOWS FROM OPERATING ACTIVITIES
Net income (loss)
Adjustments to reconcile net income to net cash from operations:
  Depreciation and amortization
  Stock-based compensation
  Amortization of debt issuance costs
  Deferred income taxes
  Loss (gain) on disposal of assets
  Impairment charges
  Other non-cash items
Changes in operating assets and liabilities:
  Accounts receivable
  Inventory
  Prepaid expenses and other assets
  Accounts payable
  Accrued liabilities
  Deferred revenue
  Other liabilities
Net Cash Provided by (Used in) Operating Activities

CASH FLOWS FROM INVESTING ACTIVITIES
  Purchases of property and equipment
  Purchases of investments
  Proceeds from sale/maturity of investments
  Acquisitions, net of cash acquired
  Other investing activities
Net Cash Provided by (Used in) Investing Activities

CASH FLOWS FROM FINANCING ACTIVITIES
  Proceeds from issuance of debt
  Repayment of debt
  Proceeds from issuance of common stock
  Repurchases of common stock
  Dividends paid
  Payment of debt issuance costs
  Other financing activities
Net Cash Provided by (Used in) Financing Activities

Effect of exchange rate changes on cash

Net Increase (Decrease) in Cash and Cash Equivalents
Cash and cash equivalents, beginning of period
Cash and cash equivalents, end of period
```
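
The sign logic of the indirect method can be sketched as follows: an increase in an operating asset reduces cash, and an increase in an operating liability adds to it. The helper name and amounts are hypothetical, and the balance changes are assumed to exclude acquisitions, FX translation, and other non-cash movements.

```python
Balances = dict[str, tuple[int, int]]  # account -> (beginning, ending)


def operating_cash_flow(
    net_income: int,
    non_cash: dict[str, int],
    operating_assets: Balances,
    operating_liabilities: Balances,
) -> int:
    """Reconcile net income to net cash from operating activities."""
    # Asset increases use cash, so the change is beginning minus ending.
    asset_effect = sum(begin - end for begin, end in operating_assets.values())
    # Liability increases provide cash, so the change is ending minus beginning.
    liability_effect = sum(end - begin for begin, end in operating_liabilities.values())
    return net_income + sum(non_cash.values()) + asset_effect + liability_effect


# Hypothetical amounts, in thousands.
operating = operating_cash_flow(
    net_income=100,
    # Gains are negative: the sale proceeds belong in investing activities.
    non_cash={"D&A": 40, "Stock-based compensation": 15, "Gain on disposal": -5},
    operating_assets={"Accounts receivable": (300, 330), "Inventory": (200, 190)},
    operating_liabilities={"Accounts payable": (240, 250), "Deferred revenue": (80, 100)},
)
investing, financing, fx_effect = -90, -40, -5
beginning_cash = 475
ending_cash = beginning_cash + operating + investing + financing + fx_effect
print(operating, ending_cash)  # 160 500
```

The computed ending cash should agree with the cash balance on the balance sheet; a difference points to a missing or misclassified item.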

## Common Adjustments and Reclassifications

### Period-End Adjustments

1. **Accruals:** Record expenses incurred but not yet paid (AP accruals, payroll accruals, interest accruals)
2. **Deferrals:** Adjust prepaid expenses, deferred revenue, and deferred costs for the period
3. **Depreciation and amortization:** Book periodic depreciation/amortization from fixed asset and intangible schedules
4. **Bad debt provision:** Adjust the allowance for credit losses based on aging analysis and historical loss rates, updated for current conditions and reasonable and supportable forecasts (ASC 326)
5. **Inventory adjustments:** Record write-downs for obsolete, slow-moving, or impaired inventory
6. **FX revaluation:** Revalue foreign-currency-denominated monetary assets and liabilities at period-end rates
7. **Tax provision:** Record current and deferred income tax expense
8. **Fair value adjustments:** Mark investments, derivatives, and other fair-value items to market
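
A sketch of the arithmetic behind items 3, 4, and 6. The helper names, aging buckets, loss rates, and exchange rates are hypothetical. Straight-line depreciation is an assumed method, and the loss rates are assumed to already reflect any forward-looking adjustment.

```python
from decimal import Decimal


def monthly_depreciation(cost: Decimal, salvage: Decimal, life_months: int) -> Decimal:
    """Assumed method: straight-line over the useful life."""
    return (cost - salvage) / life_months


def allowance_true_up(
    aging: dict[str, Decimal], loss_rates: dict[str, Decimal], booked: Decimal
) -> Decimal:
    """Expense needed to bring the allowance up to the required balance."""
    required = sum(balance * loss_rates[bucket] for bucket, balance in aging.items())
    return required - booked


def fx_gain_or_loss(
    foreign_amount: Decimal, booked_rate: Decimal, closing_rate: Decimal, is_asset: bool
) -> Decimal:
    """Positive is a gain; rates are functional currency per foreign unit."""
    change = foreign_amount * (closing_rate - booked_rate)
    # A stronger foreign currency raises asset values and the cost of liabilities.
    return change if is_asset else -change


# Hypothetical inputs.
aging = {"0-30": Decimal("800000"), "31-90": Decimal("150000"), "90+": Decimal("50000")}
rates = {"0-30": Decimal("0.01"), "31-90": Decimal("0.05"), "90+": Decimal("0.30")}

depreciation = monthly_depreciation(Decimal("130000"), Decimal("10000"), 48)
provision = allowance_true_up(aging, rates, booked=Decimal("25000"))
fx = fx_gain_or_loss(Decimal("100000"), Decimal("1.08"), Decimal("1.10"), is_asset=False)
print(depreciation, provision, fx)  # 2500 5500.00 -2000.00
```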

### Reclassifications

1. **Current/non-current reclassification:** Reclassify the portion of long-term debt due within 12 months of the balance sheet date to current
2. **Contra account netting:** Net allowances against gross receivables, accumulated depreciation against gross assets
3. **Intercompany elimination:** Eliminate intercompany balances and transactions in consolidation
4. **Discontinued operations:** Reclassify results of discontinued operations to a separate line item
5. **Equity method adjustments:** Record share of investee income/loss for equity method investments
6. **Segment reclassifications:** Ensure transactions are properly classified by operating segment
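
Item 1 can be sketched by splitting a principal repayment schedule at the 12-month mark. The `split_debt` helper and the schedule are hypothetical; the sketch assumes a month-end balance sheet date and ignores covenant violations and refinancing arrangements, which can change the classification.

```python
import calendar
from datetime import date


def split_debt(schedule: list[tuple[date, int]], period_end: date) -> tuple[int, int]:
    """Return (current, non-current) principal from a repayment schedule."""
    # Assumption: period_end is a month-end, so the cutoff is the last day
    # of the same month one year later.
    year = period_end.year + 1
    last_day = calendar.monthrange(year, period_end.month)[1]
    cutoff = date(year, period_end.month, last_day)
    current = sum(amount for due, amount in schedule if due <= cutoff)
    non_current = sum(amount for due, amount in schedule if due > cutoff)
    return current, non_current


# Hypothetical schedule of remaining principal payments.
schedule = [
    (date(2025, 6, 30), 50_000),
    (date(2025, 12, 31), 50_000),
    (date(2026, 6, 30), 400_000),
]
print(split_debt(schedule, date(2024, 12, 31)))  # (100000, 400000)
```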
