---
name: journal-entry-prep
description: Prepare journal entries with proper debits, credits, and supporting documentation for month-end close. Use when booking accruals, prepaid amortization, fixed asset depreciation, payroll entries, revenue recognition, or any manual journal entry.
user-invocable: false
---

# Journal Entry Preparation

**Important**: This skill assists with journal entry workflows but does not provide financial advice. All entries should be reviewed by qualified financial professionals before posting.

This skill covers best practices, standard entry types, documentation requirements, and review workflows for preparing journal entries.

## Standard Accrual Types and Their Entries

### Accounts Payable Accruals

Accrue for goods or services received but not yet invoiced at period end.

**Typical entry:**
- Debit: Expense account (or capitalize if asset-qualifying)
- Credit: Accrued liabilities

**Sources for calculation:**
- Open purchase orders with confirmed receipts
- Contracts with services rendered but unbilled
- Recurring vendor arrangements (utilities, subscriptions, professional services)
- Employee expense reports submitted but not yet processed

**Key considerations:**
- Reverse in the following period (auto-reversal recommended)
- Use a consistent estimation methodology from period to period
- Document the basis for each estimate (PO amount, contract terms, historical run-rate)
- Compare actual invoiced amounts against the accrual to refine future estimates
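
A minimal sketch of an AP accrual and its auto-reversal, assuming the accrual equals the value received minus the amount already invoiced and the reversal posts on the first day of the next period. The account names, the `ap_accrual` helper, and the amounts are hypothetical.

```python
from datetime import date, timedelta
from decimal import Decimal

# Hypothetical account names; substitute your chart of accounts.
EXPENSE = "Professional Services Expense"
ACCRUED = "Accrued Liabilities"
ZERO = Decimal("0.00")


def ap_accrual(received, invoiced, period_end):
    """Return (accrual, reversal) entries, or None if nothing is unbilled."""
    amount = received - invoiced
    if amount <= 0:
        return None
    # Each line is (account, debit, credit).
    accrual = {
        "date": period_end,
        "lines": [(EXPENSE, amount, ZERO), (ACCRUED, ZERO, amount)],
    }
    # Assumption: the reversal posts the day after period end, sides swapped.
    reversal = {
        "date": period_end + timedelta(days=1),
        "lines": [(acct, cr, dr) for acct, dr, cr in accrual["lines"]],
    }
    return accrual, reversal


accrual, reversal = ap_accrual(Decimal("12000.00"), Decimal("7500.00"), date(2025, 1, 31))

# When the invoice arrives, the gap versus the accrual lands in the new period.
actual_invoice = Decimal("4650.00")  # hypothetical amount
variance = actual_invoice - accrual["lines"][0][1]
print(variance)  # 150.00
```

Because the reversal offsets the invoice when it posts, only the variance affects the following period's expense.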

### Fixed Asset Depreciation

Book periodic depreciation for tangible assets and amortization for finite-lived intangible assets.

**Typical entry:**
- Debit: Depreciation/amortization expense (by department or cost center)
- Credit: Accumulated depreciation/amortization

**Depreciation methods:**
- **Straight-line:** (Cost - Salvage) / Useful life; the most common method for financial reporting
- **Declining balance:** Accelerated method that applies a fixed rate to opening net book value, stopping at salvage value
- **Units of production:** (Cost - Salvage) × (Actual usage or output in the period / Total expected usage or output)
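
The three methods can be compared on one asset with a short sketch. It assumes full-year periods with no mid-period convention; the function names, the asset figures, and the 40% declining rate (double the straight-line rate for a five-year life) are hypothetical.

```python
from decimal import Decimal, ROUND_HALF_UP

CENT = Decimal("0.01")


def to_cents(value):
    """Round a Decimal to two places, half up."""
    return value.quantize(CENT, rounding=ROUND_HALF_UP)


def straight_line(cost, salvage, life):
    """Equal charge per period."""
    return to_cents((cost - salvage) / life)


def declining_balance(cost, salvage, rate, periods):
    """Fixed rate on opening net book value, capped so NBV never drops below salvage."""
    nbv, charges = cost, []
    for _ in range(periods):
        charge = to_cents(min(nbv * rate, nbv - salvage))
        charges.append(charge)
        nbv -= charge
    return charges


def units_of_production(cost, salvage, units_used, total_units):
    """Depreciable base times the share of expected usage consumed this period."""
    return to_cents((cost - salvage) * units_used / total_units)


# Hypothetical asset: 50,000 cost, 5,000 salvage, five-year life.
cost, salvage = Decimal("50000"), Decimal("5000")
sl = straight_line(cost, salvage, 5)                            # 9000.00
db = declining_balance(cost, salvage, Decimal("0.40"), 5)       # first year 20000.00, last 1480.00
uop = units_of_production(cost, salvage, 12_000, 100_000)       # 5400.00
```

With lower rates, declining balance may not reach salvage value by the end of the useful life; many policies switch to straight-line partway through, which this sketch omits.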

**Key considerations:**
- Run depreciation from the fixed asset register or schedule
- Verify new additions are set up with correct useful life and method
- Check for disposals or impairments requiring write-off
- Ensure consistency between book and tax depreciation tracking

### Prepaid Expense Amortization

Amortize prepaid expenses over their benefit period.

**Typical entry:**
- Debit: Expense account (insurance, software, rent, etc.)
- Credit: Prepaid expense

**Common prepaid categories:**
- Insurance premiums (typically 12-month policies)
- Software licenses and subscriptions
- Prepaid rent (if applicable under lease terms)
- Prepaid maintenance contracts
- Conference and event deposits

**Key considerations:**
- Maintain an amortization schedule with start/end dates and monthly amounts
- Identify immaterial prepaid items that should be expensed in full rather than amortized
- Check for cancelled or terminated contracts whose remaining non-refundable balance must be expensed early
- Verify new prepaids are added to the schedule promptly
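
A minimal amortization schedule might look like this, assuming straight-line expense over whole months with the final month absorbing rounding. The `amortization_schedule` helper and the 12-month premium are hypothetical.

```python
from decimal import Decimal, ROUND_HALF_UP

CENT = Decimal("0.01")


def amortization_schedule(total, start_year, start_month, months):
    """Return rows of (period, expense, remaining prepaid balance)."""
    monthly = (total / months).quantize(CENT, rounding=ROUND_HALF_UP)
    balance, rows = total, []
    for i in range(months):
        # Roll the month forward, carrying into the next year when needed.
        year, month_index = divmod(start_year * 12 + start_month - 1 + i, 12)
        # Assumption: the last month takes whatever remains so the balance clears.
        expense = balance if i == months - 1 else monthly
        balance -= expense
        rows.append((f"{year}-{month_index + 1:02d}", expense, balance))
    return rows


# Hypothetical 10,000 insurance premium covering March 2025 to February 2026.
schedule = amortization_schedule(Decimal("10000.00"), 2025, 3, 12)
for period, expense, remaining in schedule:
    print(period, expense, remaining)
```

Each row supports one monthly entry (debit expense, credit prepaid), and the remaining balance is the figure to tie to the general ledger.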

### Payroll Accruals

Accrue compensation and related costs for the period.

**Typical entries:**

*Salary accrual (for pay periods not aligned with month-end):*
- Debit: Salary expense (by department)
- Credit: Accrued payroll

*Bonus accrual:*
- Debit: Bonus expense (by department)
- Credit: Accrued bonus

*Benefits accrual:*
- Debit: Benefits expense
- Credit: Accrued benefits

*Payroll tax accrual:*
- Debit: Payroll tax expense
- Credit: Accrued payroll taxes

**Key considerations:**
- Calculate the salary accrual as working days earned but unpaid at period end divided by total working days in the pay period, times gross pay for that pay period
- Align bonus accruals with plan terms (target amounts, performance metrics, payout timing)
- Include employer-side taxes and benefits (FICA, FUTA, health insurance, 401(k) match)
- Track PTO/vacation accrual liability if required by policy or jurisdiction
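
The working-day proration can be sketched as follows, assuming a Monday to Friday week with no holidays and a pay period that straddles month-end. The helper names and payroll amount are hypothetical, and the flat 7.65% employer FICA rate ignores the Social Security wage base, FUTA, and state taxes.

```python
from datetime import date, timedelta
from decimal import Decimal, ROUND_HALF_UP

CENT = Decimal("0.01")
EMPLOYER_FICA = Decimal("0.0765")  # simplification: flat rate, no wage base cap


def working_days(start, end):
    """Count Monday-Friday dates from start to end, inclusive (holidays ignored)."""
    span = (end - start).days + 1
    return sum(1 for i in range(span) if (start + timedelta(days=i)).weekday() < 5)


def salary_accrual(gross, pay_start, pay_end, period_end):
    """Return (salary, employer tax) earned through period_end but not yet paid."""
    earned = working_days(pay_start, period_end)
    total = working_days(pay_start, pay_end)
    salary = (gross * earned / total).quantize(CENT, rounding=ROUND_HALF_UP)
    tax = (salary * EMPLOYER_FICA).quantize(CENT, rounding=ROUND_HALF_UP)
    return salary, tax


# Hypothetical biweekly payroll: 3 of its 10 working days fall in April.
salary, tax = salary_accrual(
    Decimal("200000.00"), date(2025, 4, 28), date(2025, 5, 9), date(2025, 4, 30)
)
print(salary, tax)  # 60000.00 4590.00
```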

### Revenue Recognition

Recognize revenue when, or as, performance obligations are satisfied by transferring goods or services to the customer.

**Typical entries:**

*Recognize previously deferred revenue:*
- Debit: Deferred revenue
- Credit: Revenue

*Recognize revenue with new receivable:*
- Debit: Accounts receivable
- Credit: Revenue

*Defer amounts received or billed in advance:*
- Debit: Cash / Accounts receivable
- Credit: Deferred revenue

**Key considerations:**
- Follow the ASC 606 five-step framework for contracts with customers
- Identify the contract with the customer
- Identify the distinct performance obligations in each contract
- Determine the transaction price (including variable consideration)
- Allocate the transaction price to the performance obligations
- Recognize revenue when or as performance obligations are satisfied
- Maintain contract-level detail for audit support
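
A minimal sketch of the allocation and recognition steps, assuming the price is allocated by relative standalone selling price (SSP) and the full contract was billed up front. It does not handle discounts or variable consideration assigned to specific obligations; the obligation names, SSPs, progress measures, and helper are hypothetical.

```python
from decimal import Decimal, ROUND_HALF_UP

CENT = Decimal("0.01")


def allocate(price, ssp):
    """Allocate price in proportion to SSP; the last obligation absorbs rounding."""
    total = sum(ssp.values())
    names = list(ssp)
    allocated = {
        name: (price * ssp[name] / total).quantize(CENT, rounding=ROUND_HALF_UP)
        for name in names[:-1]
    }
    allocated[names[-1]] = price - sum(allocated.values())
    return allocated


# Hypothetical contract: 90,000 price against 100,000 of combined SSP.
price = Decimal("90000.00")
ssp = {"license": Decimal("60000"), "implementation": Decimal("15000"), "support": Decimal("25000")}
allocated = allocate(price, ssp)

# Hypothetical progress at month-end: delivered, 40% complete, 1 of 12 months.
progress = {"license": Decimal(1), "implementation": Decimal("0.40"), "support": Decimal(1) / 12}
recognized = {
    name: (amount * progress[name]).quantize(CENT, rounding=ROUND_HALF_UP)
    for name, amount in allocated.items()
}

# Debit deferred revenue and credit revenue for the recognized total.
revenue = sum(recognized.values())  # 61275.00
deferred = price - revenue          # 28725.00
```

Keeping the per-obligation amounts provides the contract-level detail auditors request.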

## Supporting Documentation Requirements

Every journal entry should have:

1. **Entry description/memo:** Clear, specific description of what the entry records and why
2. **Calculation support:** How amounts were derived (formula, schedule, source data reference)
3. **Source documents:** Reference to the underlying transactions or events (PO numbers, invoice numbers, contract references, payroll register)
4. **Period:** The accounting period the entry applies to
5. **Preparer identification:** Who prepared the entry and when
6. **Approval:** Evidence of review and approval per the authorization matrix
7. **Reversal indicator:** Whether the entry auto-reverses and the reversal date
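
One way to enforce these seven requirements is to model them as a record and report what is missing before posting. This is a sketch only; the `EntrySupport` class, its field names, and the sample values are hypothetical rather than any ERP's schema.

```python
from dataclasses import dataclass
from datetime import date
from typing import List, Optional


@dataclass
class EntrySupport:
    """Hypothetical support record mirroring the seven documentation items."""
    memo: str
    calculation_ref: str
    source_docs: List[str]
    period: str
    prepared_by: str
    prepared_on: date
    approved_by: Optional[str] = None
    auto_reverse: bool = False
    reversal_date: Optional[date] = None

    def gaps(self):
        """Return the names of required fields that are empty."""
        required = ("memo", "calculation_ref", "source_docs", "period",
                    "prepared_by", "prepared_on", "approved_by")
        missing = [name for name in required if not getattr(self, name)]
        # An auto-reversing entry also needs its reversal date.
        if self.auto_reverse and self.reversal_date is None:
            missing.append("reversal_date")
        return missing


# Hypothetical draft: prepared, but not yet approved or given a reversal date.
draft = EntrySupport(
    memo="Accrue January legal fees, services rendered but unbilled",
    calculation_ref="accrual_schedule.xlsx",
    source_docs=["PO-1001"],
    period="2025-01",
    prepared_by="staff_accountant",
    prepared_on=date(2025, 2, 3),
    auto_reverse=True,
)
print(draft.gaps())  # ['approved_by', 'reversal_date']
```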

## Review and Approval Workflows

### Typical Approval Matrix

| Entry Type | Amount Threshold | Approver |
|-----------|-----------------|----------|
| Standard recurring | Any amount | Accounting manager |
| Non-recurring / manual | < $50K | Accounting manager |
| Non-recurring / manual | $50K - $250K | Controller |
| Non-recurring / manual | > $250K | CFO / VP Finance |
| Top-side / consolidation | Any amount | Controller or above |
| Out-of-period adjustments | Any amount | Controller or above |

*Note: Thresholds should be set based on your organization's materiality and risk tolerance.*
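
The matrix translates into a small routing rule. This sketch assumes the amount is the entry's total debits and that exactly $50K and exactly $250K fall in the Controller band; the entry-type keys and the `required_approver` function are hypothetical.

```python
from decimal import Decimal


def required_approver(entry_type, amount):
    """Return the approver for an entry; amount is assumed to be total debits."""
    if entry_type == "recurring":
        return "Accounting manager"
    if entry_type in ("top_side", "out_of_period"):
        return "Controller or above"
    if entry_type == "manual":
        if amount < Decimal("50000"):
            return "Accounting manager"
        if amount <= Decimal("250000"):  # assumption: both band edges are inclusive
            return "Controller"
        return "CFO / VP Finance"
    # Fail loudly so an unclassified entry is never routed by default.
    raise ValueError(f"Unknown entry type: {entry_type}")


print(required_approver("manual", Decimal("75000")))  # Controller
```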

### Review Checklist

Before approving a journal entry, the reviewer should verify:

- [ ] Debits equal credits (entry is balanced)
- [ ] Correct accounting period (not posting to a closed period)
- [ ] Account codes exist and are appropriate for the transaction
- [ ] Amounts are mathematically accurate and supported by calculations
- [ ] Description is clear, specific, and sufficient for audit purposes
- [ ] Department/cost center/project coding is correct
- [ ] Treatment is consistent with prior periods and accounting policies
- [ ] Auto-reversal is set appropriately (accruals should reverse)
- [ ] Supporting documentation is complete and referenced
- [ ] Entry amount is within the preparer's authority level
- [ ] No duplicate of an existing entry
- [ ] Unusual or large amounts are explained and justified
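
Some of these checks are mechanical and can run before a reviewer sees the entry. A minimal sketch covering balance, open period, valid accounts, and department coding, assuming a hypothetical entry layout, account codes, and `precheck` function:

```python
from decimal import Decimal


def precheck(entry, open_periods, chart_of_accounts):
    """Return a list of findings; an empty list means the mechanical checks passed."""
    findings = []
    debits = sum(line["debit"] for line in entry["lines"])
    credits = sum(line["credit"] for line in entry["lines"])
    if debits != credits:
        findings.append(f"unbalanced by {debits - credits}")
    if entry["period"] not in open_periods:
        findings.append("period closed")
    for line in entry["lines"]:
        if line["account"] not in chart_of_accounts:
            findings.append(f"unknown account {line['account']}")
        if not line.get("department"):  # assumption: every line needs a department
            findings.append(f"missing department on {line['account']}")
    return findings


# Hypothetical entry with transposed digits in the credit amount and account code.
entry = {
    "period": "2025-01",
    "lines": [
        {"account": "6100", "debit": Decimal("540.00"), "credit": Decimal("0"), "department": "Legal"},
        {"account": "2010", "debit": Decimal("0"), "credit": Decimal("450.00"), "department": "Legal"},
    ],
}
findings = precheck(entry, {"2025-01"}, {"6100", "2100"})
print(findings)  # ['unbalanced by 90.00', 'unknown account 2010']
```

Judgment items, such as whether the account suits the transaction or the explanation is sufficient, still require the reviewer.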

## Common Errors to Check For

1. **Unbalanced entries:** Debits do not equal credits (the system should prevent this, but check manual entries)
2. **Wrong period:** Entry posted to an incorrect or already-closed period
3. **Wrong sign:** Debit entered as credit or vice versa
4. **Duplicate entries:** Same transaction recorded twice (check for duplicates before posting)
5. **Wrong account:** Entry posted to incorrect GL account (especially similar account codes)
6. **Missing reversal:** Accrual entry not set to auto-reverse, causing double-counting
7. **Stale accruals:** Recurring accruals not updated for changed circumstances
8. **Round-number estimates:** Suspiciously round amounts that may not reflect actual calculations
9. **Incorrect FX rates:** Foreign currency entries using the wrong exchange rate or rate date
10. **Missing intercompany elimination:** Entries between related entities without a corresponding elimination entry
11. **Capitalization errors:** Costs expensed that should be capitalized, or capitalized that should be expensed
12. **Cut-off errors:** Transactions recorded in a period other than the one in which delivery or service occurred
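
Duplicates, round-number estimates, and cut-off errors lend themselves to a scan across the period's entries. A sketch under assumptions: a duplicate shares account, amount, and source reference, and "round" means a multiple of 1,000. The field names, the `scan` function, and the sample entries are hypothetical.

```python
from datetime import date
from decimal import Decimal


def scan(entries, round_unit=Decimal("1000")):
    """Return (entry id, flag) pairs for follow-up."""
    flags, seen = [], {}
    for e in entries:
        # Assumption: same account, amount, and reference indicates a duplicate.
        key = (e["account"], e["amount"], e["ref"])
        if key in seen:
            flags.append((e["id"], f"possible duplicate of {seen[key]}"))
        else:
            seen[key] = e["id"]
        if e["amount"] % round_unit == 0:
            flags.append((e["id"], "round amount"))
        # Cut-off: the service month should match the posting period.
        if e["service_date"].strftime("%Y-%m") != e["period"]:
            flags.append((e["id"], "cut-off"))
    return flags


# Hypothetical January postings.
entries = [
    {"id": "JE-1", "account": "6100", "amount": Decimal("4500.00"), "ref": "PO-1001",
     "period": "2025-01", "service_date": date(2025, 1, 20)},
    {"id": "JE-2", "account": "6100", "amount": Decimal("4500.00"), "ref": "PO-1001",
     "period": "2025-01", "service_date": date(2025, 1, 20)},
    {"id": "JE-3", "account": "6200", "amount": Decimal("20000.00"), "ref": "EST-7",
     "period": "2025-01", "service_date": date(2025, 2, 3)},
]
for entry_id, flag in scan(entries):
    print(entry_id, flag)
```

Flags are prompts for investigation, not proof of error; a fixed monthly retainer, for example, is legitimately round.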
