---
name: journal-entry
description: Prepare journal entries with proper debits, credits, and supporting detail. Use when booking month-end accruals (AP, payroll, prepaid), recording depreciation or amortization, posting revenue recognition or deferred revenue adjustments, or documenting an entry for audit review.
argument-hint: "<entry type> [period]"
---

# Journal Entry Preparation

> If you see unfamiliar placeholders or need to check which tools are connected, see [CONNECTORS.md](../../CONNECTORS.md).

**Important**: This command assists with journal entry workflows but does not provide financial advice. All entries should be reviewed by qualified financial professionals before posting.

Prepare journal entries with proper debits, credits, supporting detail, and review documentation.

## Usage

```
/je <type> <period>
```

### Arguments

- `type` — The journal entry type. One of:
  - `ap-accrual` — Accounts payable accruals for goods/services received but not yet invoiced
  - `fixed-assets` — Depreciation and amortization entries for fixed assets and intangibles
  - `prepaid` — Amortization of prepaid expenses (insurance, software, rent, etc.)
  - `payroll` — Payroll accruals including salaries, benefits, taxes, and bonus accruals
  - `revenue` — Revenue recognition entries including deferred revenue adjustments
- `period` — The accounting period (e.g., `2024-12`, `2024-Q4`, `2024`)
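
Each `period` format has to resolve to a start and end date, since the entry is dated at period end. A minimal sketch, assuming a calendar fiscal year; the `period_bounds` helper is hypothetical.

```python
import calendar
import re
from datetime import date


def period_bounds(period: str) -> tuple[date, date]:
    """Hypothetical helper: return (first day, last day) of the period."""
    # Accepts YYYY-MM, YYYY-Qn, or YYYY.
    match = re.fullmatch(r"(\d{4})(?:-(0[1-9]|1[0-2])|-Q([1-4]))?", period)
    if match is None:
        raise ValueError(f"Unrecognized period: {period!r}")
    year, month, quarter = match.groups()
    # Assumption: the fiscal year follows the calendar year.
    if month:
        first = last = int(month)
    elif quarter:
        last = int(quarter) * 3
        first = last - 2
    else:
        first, last = 1, 12
    last_day = calendar.monthrange(int(year), last)[1]
    return date(int(year), first, 1), date(int(year), last, last_day)


print(period_bounds("2024-Q4")[1])  # 2024-12-31
```

A non-calendar fiscal year would need a month offset or a lookup against the company's fiscal calendar.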

## Workflow

### 1. Gather Source Data

If ~~erp or ~~data warehouse is connected:
- Pull the trial balance for the specified period
- Pull subledger detail for the relevant accounts
- Pull prior period entries of the same type for reference
- Identify the current GL balances for affected accounts

If no data source is connected, show this message:
> Connect ~~erp or ~~data warehouse to pull GL data automatically. You can also paste trial balance data or upload a spreadsheet.

Then prompt the user to provide:
- Trial balance or GL balances for affected accounts
- Subledger detail or supporting schedules
- Prior period entries for reference (optional)
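
Pasted data can be incomplete, so it helps to confirm the trial balance nets to zero before building on it. A minimal sketch, assuming a full trial balance pasted as CSV; the column names, account codes, amounts, and `load_trial_balance` helper are hypothetical.

```python
import csv
import io
from decimal import Decimal

# Hypothetical pasted trial balance (column names and figures are illustrative).
PASTED = """account,name,debit,credit
1000,Cash,5000.00,
1300,Prepaid insurance,1200.00,
2100,Accrued liabilities,,2200.00
3000,Equity,,4000.00
"""


def load_trial_balance(text: str) -> dict[str, Decimal]:
    """Hypothetical helper: map account code to net balance (debits positive)."""
    balances: dict[str, Decimal] = {}
    for row in csv.DictReader(io.StringIO(text)):
        debit = Decimal(row["debit"] or "0")  # blank cells count as zero
        credit = Decimal(row["credit"] or "0")
        prior = balances.get(row["account"], Decimal("0"))
        balances[row["account"]] = prior + debit - credit
    if sum(balances.values()) != 0:
        raise ValueError("Trial balance does not net to zero")
    return balances


balances = load_trial_balance(PASTED)
print(balances["2100"])  # -2200.00
```

`Decimal` avoids binary floating-point rounding error. Skip the zero check if the user supplies only the affected accounts.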

### 2. Calculate the Entry

Follow the steps for the requested entry type:

**AP Accrual:**
- Identify goods/services received but not invoiced by period end
- Calculate accrual amounts from PO receipts, contracts, or estimates
- Debit: Expense accounts (or asset accounts for capitalizable items)
- Credit: Accrued liabilities
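
The PO-receipt approach can be sketched as follows, assuming the accrual is the uninvoiced quantity times the PO unit price for receipts dated on or before period end. The `Receipt` fields, `ap_accrual` helper, and figures are hypothetical.

```python
from collections import defaultdict
from dataclasses import dataclass
from datetime import date
from decimal import Decimal


@dataclass
class Receipt:  # hypothetical PO receipt record
    received_on: date
    account: str  # expense account, or asset account if capitalizable
    qty_received: int
    qty_invoiced: int  # quantity invoiced as of period end
    unit_price: Decimal


def ap_accrual(receipts: list[Receipt], period_end: date):
    """Return (account, debit, credit) lines for received-not-invoiced items."""
    debits = defaultdict(Decimal)
    for r in receipts:
        uninvoiced = r.qty_received - r.qty_invoiced
        # Cutoff: ignore items received after period end or already fully invoiced.
        if r.received_on <= period_end and uninvoiced > 0:
            debits[r.account] += uninvoiced * r.unit_price
    zero = Decimal("0")
    lines = [(account, amount, zero) for account, amount in sorted(debits.items())]
    lines.append(("Accrued liabilities", zero, sum(debits.values(), zero)))
    return lines


# Illustrative data; the January receipt falls after the cutoff.
receipts = [
    Receipt(date(2024, 12, 20), "Supplies expense", 100, 60, Decimal("12.50")),
    Receipt(date(2024, 12, 28), "Equipment", 2, 0, Decimal("1500.00")),
    Receipt(date(2025, 1, 3), "Supplies expense", 10, 0, Decimal("12.50")),
]
lines = ap_accrual(receipts, date(2024, 12, 31))
print(lines[-1][2])  # 3500.00
```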

**Fixed Assets:**
- Pull the fixed asset register or depreciation schedule
- Calculate period depreciation or amortization by asset class and method (straight-line, declining balance, units of production)
- Debit: Depreciation or amortization expense (by department/cost center)
- Credit: Accumulated depreciation (or accumulated amortization for intangibles)
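
A minimal sketch of one month's charge under each of the three methods, assuming a full-month convention and a double-declining rate applied to the opening monthly book value. The function names and asset figures are hypothetical.

```python
from decimal import ROUND_HALF_UP, Decimal


def to_cents(amount: Decimal) -> Decimal:
    return amount.quantize(Decimal("0.01"), rounding=ROUND_HALF_UP)


def straight_line(cost, salvage, life_months):
    # Spread the depreciable base evenly over the useful life.
    return to_cents((cost - salvage) / life_months)


def declining_balance(book_value, salvage, life_months, factor=2):
    # Assumption: rate applied monthly; never depreciate below salvage value.
    charge = book_value * factor / life_months
    return to_cents(min(charge, book_value - salvage))


def units_of_production(cost, salvage, total_units, units_used):
    # Charge in proportion to usage during the period.
    return to_cents((cost - salvage) * units_used / total_units)


# Hypothetical asset: 60,000 cost, 6,000 salvage, 60-month life, first month.
cost, salvage = Decimal("60000"), Decimal("6000")
print(straight_line(cost, salvage, 60))                    # 900.00
print(declining_balance(cost, salvage, 60))                # 2000.00
print(units_of_production(cost, salvage, 100_000, 1_500))  # 810.00
```

Use the method and partial-period convention recorded in the fixed asset register, which may differ from these assumptions.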

**Prepaid:**
- Pull the prepaid amortization schedule
- Calculate the period amortization for each prepaid item
- Debit: Expense accounts (by type — insurance, software, rent, etc.)
- Credit: Prepaid expense accounts
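
Rounding each month to the cent can leave a residual balance in the prepaid account. A minimal sketch, assuming straight-line monthly amortization with the rounding difference booked in the final month; the helper and policy amount are hypothetical.

```python
from decimal import ROUND_HALF_UP, Decimal


def amortization_schedule(total: Decimal, months: int) -> list[Decimal]:
    """Hypothetical helper: monthly expense amounts that sum exactly to total."""
    monthly = (total / months).quantize(Decimal("0.01"), rounding=ROUND_HALF_UP)
    # The last month absorbs the rounding difference so the prepaid clears to zero.
    final = total - monthly * (months - 1)
    return [monthly] * (months - 1) + [final]


# Illustrative 12-month insurance policy paid up front.
schedule = amortization_schedule(Decimal("10000.00"), 12)
print(schedule[0], schedule[-1])  # 833.33 833.37
```

Each schedule amount is that month's debit to expense and credit to the prepaid account.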

**Payroll:**
- Calculate accrued salaries for days worked but not yet paid
- Calculate accrued benefits (health, retirement contributions, PTO)
- Calculate employer payroll tax accruals
- Calculate bonus accruals (if applicable, based on plan terms)
- Debit: Salary expense, benefits expense, payroll tax expense, bonus expense (if applicable)
- Credit: Accrued payroll, accrued benefits, accrued payroll taxes, accrued bonus (if applicable)
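
A minimal sketch of the payroll accrual, assuming a monthly period, a Monday-to-Friday schedule, 260 paid workdays per year, flat benefit and tax rates on salary, and a bonus pool accrued evenly over 12 months. All names, rates, and amounts are hypothetical, not statutory figures.

```python
from datetime import date, timedelta
from decimal import ROUND_HALF_UP, Decimal


def unpaid_workdays(paid_through: date, period_end: date) -> int:
    """Count weekdays after paid_through, up to and including period_end."""
    span = (period_end - paid_through).days
    days = (paid_through + timedelta(days=i) for i in range(1, span + 1))
    return sum(day.weekday() < 5 for day in days)  # Monday=0 through Friday=4


def payroll_accrual(annual_salary, days, benefit_rate, tax_rate, bonus_pool):
    """Return {(debit account, credit account): amount}."""
    salary = annual_salary / 260 * days  # assumption: 260 paid workdays per year
    amounts = {
        ("Salary expense", "Accrued payroll"): salary,
        ("Benefits expense", "Accrued benefits"): salary * benefit_rate,
        # Assumption: flat rate on salary only, with no wage-base caps.
        ("Payroll tax expense", "Accrued payroll taxes"): salary * tax_rate,
        ("Bonus expense", "Accrued bonus"): bonus_pool / 12,
    }
    cent = Decimal("0.01")
    return {k: v.quantize(cent, rounding=ROUND_HALF_UP) for k, v in amounts.items()}


# Hypothetical inputs: last payroll covered work through Friday 2024-12-20.
days = unpaid_workdays(date(2024, 12, 20), date(2024, 12, 31))
accrual = payroll_accrual(
    Decimal("2600000"), days, Decimal("0.12"), Decimal("0.08"), Decimal("120000")
)
print(days, accrual[("Salary expense", "Accrued payroll")])  # 7 70000.00
```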

**Revenue:**
- Review contracts and performance obligations
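- Calculate revenue to recognize as each performance obligation is satisfied (at a point in time or over time)
- Adjust deferred revenue balances for the amounts recognized
- Debit: Deferred revenue for amounts billed in advance (otherwise accounts receivable or a contract asset)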
- Credit: Revenue accounts (by stream/category)
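
The debit side depends on how much was billed in advance. A minimal sketch, assuming a single obligation satisfied ratably by month, with deferred revenue released first and any remainder booked as a receivable; the `revenue_entry` helper and contract figures are hypothetical.

```python
from decimal import ROUND_HALF_UP, Decimal


def revenue_entry(price, term_months, months_elapsed, recognized, deferred):
    """Hypothetical helper: amounts to post for one ratable contract."""
    # Cumulative approach: earned to date minus revenue already recognized.
    earned = price * min(months_elapsed, term_months) / term_months
    earned = earned.quantize(Decimal("0.01"), rounding=ROUND_HALF_UP)
    to_recognize = earned - recognized
    if to_recognize < 0:
        raise ValueError("Recognized exceeds earned; flag for review")
    released = min(to_recognize, deferred)  # cannot exceed the deferred balance
    return {
        "Dr Deferred revenue": released,
        "Dr Receivable": to_recognize - released,
        "Cr Revenue": to_recognize,
    }


# Illustrative 24,000 contract over 12 months, at the end of month 3.
entry = revenue_entry(Decimal("24000"), 12, 3, Decimal("4000.00"), Decimal("1500.00"))
print(entry["Cr Revenue"], entry["Dr Receivable"])  # 2000.00 500.00
```

Whether the remainder is accounts receivable or a contract asset depends on whether the right to payment is unconditional.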

### 3. Generate the Journal Entry

Present the entry in standard format:

```
Journal Entry: [Type] — [Period]
Prepared by: [User]
Date: [Period end date]

| Line | Account Code | Account Name | Debit | Credit | Department | Memo     |
|------|--------------|--------------|-------|--------|------------|----------|
| 1    | XXXX         | [Name]       | X,XXX |        | [Dept]     | [Detail] |
| 2    | XXXX         | [Name]       |       | X,XXX  | [Dept]     | [Detail] |
|      |              | **Total**    | X,XXX | X,XXX  |            |          |

Supporting Detail:
- [Calculation basis and assumptions]
- [Reference to supporting schedule or documentation]

Reversal: [Yes/No — if yes, specify reversal date]
```
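
The line table in this template can be generated so the totals row is computed rather than typed. A minimal sketch, assuming each line is a `(code, name, debit, credit, department, memo)` tuple; the `render_lines` helper, account codes, and amounts are hypothetical.

```python
from decimal import Decimal


def render_lines(lines) -> str:
    """Hypothetical helper: render JE lines as a Markdown table with totals."""

    def fmt(amount: Decimal) -> str:
        return f"{amount:,.2f}" if amount else ""  # leave zero cells blank

    total_debit = sum(line[2] for line in lines)
    total_credit = sum(line[3] for line in lines)
    if total_debit != total_credit:
        raise ValueError("Entry is out of balance")
    rows = [
        "| Line | Account Code | Account Name | Debit | Credit | Department | Memo |",
        "|---|---|---|---|---|---|---|",
    ]
    for n, (code, name, debit, credit, dept, memo) in enumerate(lines, start=1):
        rows.append(
            f"| {n} | {code} | {name} | {fmt(debit)} | {fmt(credit)} | {dept} | {memo} |"
        )
    rows.append(f"| | | **Total** | {fmt(total_debit)} | {fmt(total_credit)} | | |")
    return "\n".join(rows)


# Illustrative depreciation entry.
amount, zero = Decimal("1900.00"), Decimal("0")
table = render_lines([
    ("6100", "Depreciation expense", amount, zero, "Operations", "Dec 2024"),
    ("1590", "Accumulated depreciation", zero, amount, "Operations", "Dec 2024"),
])
print(table)
```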

### 4. Review Checklist

Before finalizing, verify:

- [ ] Debits equal credits
- [ ] Entry is dated in the correct accounting period
- [ ] Account codes are valid and map to the right GL accounts
- [ ] Amounts are calculated correctly and tie to the supporting detail
- [ ] Memo/description is clear and specific enough for audit
- [ ] Department/cost center coding is correct
- [ ] Entry is consistent with prior period treatment
- [ ] Reversal flag is set appropriately (accruals should auto-reverse)
- [ ] Supporting documentation is referenced or attached
- [ ] Entry is within the user's approval authority
- [ ] No unusual or out-of-pattern amounts that need investigation
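
Several of these checks are mechanical and can be scripted; judgment items such as memo quality and consistency with prior treatment still need a reviewer. A minimal sketch, assuming the entry is a plain dict; the field names, chart of accounts, reversal policy, and approval limit are hypothetical.

```python
from datetime import date
from decimal import Decimal

# Hypothetical policy: these entry types are expected to carry a reversal date.
REVERSING_TYPES = {"ap-accrual", "payroll"}


def review_entry(entry, chart, start, end, approval_limit) -> list[str]:
    """Return failed checks; an empty list means all scripted checks passed."""
    issues = []
    debits = sum(line["debit"] for line in entry["lines"])
    credits = sum(line["credit"] for line in entry["lines"])
    if debits != credits:
        issues.append("Debits do not equal credits")
    if not start <= entry["date"] <= end:
        issues.append("Date is outside the accounting period")
    for line in entry["lines"]:
        if line["account"] not in chart:
            issues.append(f"Unknown account {line['account']}")
    if entry["type"] in REVERSING_TYPES and entry.get("reversal_date") is None:
        issues.append("Accrual has no reversal date")
    if debits > approval_limit:
        issues.append("Exceeds approval authority")
    return issues


# Illustrative AP accrual with the reversal date left blank.
entry = {
    "type": "ap-accrual",
    "date": date(2024, 12, 31),
    "reversal_date": None,
    "lines": [
        {"account": "6200", "debit": Decimal("500"), "credit": Decimal("0")},
        {"account": "2100", "debit": Decimal("0"), "credit": Decimal("500")},
    ],
}
issues = review_entry(
    entry, {"6200", "2100"}, date(2024, 12, 1), date(2024, 12, 31), Decimal("10000")
)
print(issues)  # ['Accrual has no reversal date']
```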

### 5. Output

Provide:
1. The formatted journal entry
2. Supporting calculations
3. Comparison to prior period entry of the same type (if available)
4. Any items flagged for review or follow-up
5. Instructions for posting (manual entry or upload format for the user's ERP)
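
The prior period comparison (item 3) can also produce the review flags (item 4). A minimal sketch, assuming an account is flagged when its change exceeds both a percentage and an absolute threshold; the 10% and 1,000 thresholds, the helper, and the amounts are hypothetical.

```python
from decimal import Decimal


def compare_to_prior(current, prior, pct=Decimal("0.10"), floor=Decimal("1000")):
    """Hypothetical helper: {account: (current, prior, change, flagged)}."""
    zero = Decimal("0")
    report = {}
    # The key union includes accounts that appear in only one of the periods.
    for account in sorted(current.keys() | prior.keys()):
        now, before = current.get(account, zero), prior.get(account, zero)
        change = now - before
        flagged = abs(change) > floor and abs(change) > pct * abs(before)
        report[account] = (now, before, change, flagged)
    return report


# Illustrative payroll accruals for two consecutive periods.
current = {
    "Salary expense": Decimal("70000"),
    "Benefits expense": Decimal("8400"),
    "Bonus expense": Decimal("10000"),
}
prior = {"Salary expense": Decimal("68000"), "Benefits expense": Decimal("5000")}
report = compare_to_prior(current, prior)
flagged = [account for account, row in report.items() if row[3]]
print(flagged)  # ['Benefits expense', 'Bonus expense']
```

Requiring both thresholds avoids flagging large percentage swings on small balances. Replace the defaults with the company's own review thresholds.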
