---
name: reconciliation
description: Reconcile accounts by comparing GL balances to subledgers, bank statements, or third-party data. Use when performing bank reconciliations, GL-to-subledger recs, intercompany reconciliations, or identifying and categorizing reconciling items.
argument-hint: "<account> [period]"
---

# Reconciliation

**Important**: This skill assists with reconciliation workflows but does not provide financial advice. All reconciliations should be reviewed by qualified financial professionals before sign-off.

Methodology and best practices for account reconciliation, including GL-to-subledger, bank, and intercompany reconciliations. Covers reconciling item categorization, aging analysis, and escalation.

## Reconciliation Types

### GL to Subledger Reconciliation

Compare the general ledger control account balance to the detailed subledger balance.

**Common accounts:**
- Accounts receivable (GL control vs AR subledger aging)
- Accounts payable (GL control vs AP subledger aging)
- Fixed assets (GL control vs fixed asset register)
- Inventory (GL control vs inventory valuation report)
- Prepaid expenses (GL control vs prepaid amortization schedule)
- Accrued liabilities (GL control vs accrual detail schedules)

**Process:**
1. Pull GL balance for the control account as of period end
2. Pull subledger trial balance or detail report as of the same date
3. Compare totals; they should match if the subledger posts to the GL in real time
4. Investigate any differences (timing of posting, manual entries not reflected, interface errors)

**Common causes of differences:**
- Manual journal entries posted to the control account but not reflected in the subledger
- Subledger transactions not yet interfaced to the GL
- Timing differences in batch posting
- Reclassification entries in the GL without subledger adjustment
- System interface errors or failed postings
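
The comparison and investigation steps can be sketched by computing the total difference and then breaking it down by reference. This is a minimal sketch, assuming both sides export `(reference, amount)` rows with a shared reference and sign convention; the function names, references, and amounts are hypothetical.

```python
from collections import defaultdict
from decimal import Decimal

ZERO = Decimal("0")


def totals_by_ref(rows):
    """Sum (reference, amount) rows so repeated postings are combined."""
    totals = defaultdict(Decimal)
    for ref, amount in rows:
        totals[ref] += amount
    return totals


def reconcile_gl_to_subledger(gl_rows, sub_rows):
    """Hypothetical helper: return (GL minus subledger total, per-reference differences)."""
    gl, sub = totals_by_ref(gl_rows), totals_by_ref(sub_rows)
    items = {}
    for ref in sorted(gl.keys() | sub.keys()):
        diff = gl.get(ref, ZERO) - sub.get(ref, ZERO)
        if diff != 0:
            items[ref] = diff
    total = sum(gl.values(), ZERO) - sum(sub.values(), ZERO)
    return total, items


# Illustrative data: JE-9 is a manual GL entry, INV-3 has not interfaced yet.
gl_rows = [("INV-1", Decimal("500.00")), ("INV-2", Decimal("250.00")),
           ("JE-9", Decimal("75.00"))]
sub_rows = [("INV-1", Decimal("500.00")), ("INV-2", Decimal("250.00")),
            ("INV-3", Decimal("120.00"))]

total, items = reconcile_gl_to_subledger(gl_rows, sub_rows)
print(total)  # -45.00
print(items)  # {'INV-3': Decimal('-120.00'), 'JE-9': Decimal('75.00')}
```

The net difference of -45.00 hides two offsetting items, which is why a per-reference breakdown is useful. If the GL receives summarized postings, a batch ID may be the only usable reference.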

### Bank Reconciliation

Compare the GL cash balance to the bank statement balance.

**Process:**
1. Obtain the bank statement balance as of period end
2. Pull the GL cash account balance as of the same date
3. Identify outstanding checks (issued but not cleared at the bank)
4. Identify deposits in transit (recorded in GL but not yet credited by bank)
5. Identify bank charges, interest, or adjustments not yet recorded in GL
6. Adjust both sides and confirm the adjusted bank balance equals the adjusted GL balance

**Standard format:**

```
Balance per bank statement:         $XX,XXX
Add: Deposits in transit            $X,XXX
Less: Outstanding checks           ($X,XXX)
Add/Less: Bank errors               $X,XXX
Adjusted bank balance:              $XX,XXX

Balance per general ledger:         $XX,XXX
Add: Interest/credits not recorded  $X,XXX
Less: Bank fees not recorded       ($X,XXX)
Add/Less: GL errors                 $X,XXX
Adjusted GL balance:                $XX,XXX

Difference:                         $0.00
```
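
The arithmetic in this format can be sketched as a small function. It assumes deposits, checks, credits, and fees are entered as positive amounts, while the two error lines are signed corrections; the function name, parameter names, and figures are hypothetical.

```python
from decimal import Decimal


def bank_reconciliation(*, bank_balance, deposits_in_transit, outstanding_checks,
                        bank_errors, gl_balance, unrecorded_credits,
                        unrecorded_fees, gl_errors):
    """Hypothetical helper: return (adjusted bank, adjusted GL, difference)."""
    # Assumption: bank_errors and gl_errors are signed; other adjustments are positive.
    adjusted_bank = (bank_balance + deposits_in_transit
                     - outstanding_checks + bank_errors)
    adjusted_gl = gl_balance + unrecorded_credits - unrecorded_fees + gl_errors
    return adjusted_bank, adjusted_gl, adjusted_bank - adjusted_gl


# Illustrative figures only.
adj_bank, adj_gl, difference = bank_reconciliation(
    bank_balance=Decimal("52000.00"),
    deposits_in_transit=Decimal("4000.00"),
    outstanding_checks=Decimal("6500.00"),
    bank_errors=Decimal("0.00"),
    gl_balance=Decimal("49430.00"),
    unrecorded_credits=Decimal("120.00"),
    unrecorded_fees=Decimal("50.00"),
    gl_errors=Decimal("0.00"),
)
print(adj_bank, adj_gl, difference)  # 49500.00 49500.00 0.00
```

`Decimal` is used instead of `float` so that cent amounts add exactly and a zero difference really is zero.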

### Intercompany Reconciliation

Reconcile balances between related entities to ensure they net to zero on consolidation.

**Process:**
1. Pull intercompany receivable/payable balances for each entity pair
2. Compare Entity A's receivable from Entity B to Entity B's payable to Entity A
3. Identify and resolve differences
4. Confirm all intercompany transactions have been recorded on both sides
5. Verify elimination entries are correct for consolidation

**Common causes of differences:**
- Transactions recorded by one entity but not the other (timing)
- Different FX rates used by each entity
- Misclassification (intercompany vs third-party)
- Disputed amounts or unapplied payments
- Different period-end cut-off practices across entities
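
The pairwise comparison can be sketched by matching each receivable to its mirror-image payable. This sketch assumes both sides are stated in the same currency and as positive amounts; the key layout, entity names, and balances are hypothetical.

```python
from decimal import Decimal

ZERO = Decimal("0")


def intercompany_differences(receivables, payables):
    """Hypothetical helper: return receivable minus payable for each unmatched pair.

    Assumed layout: receivables[(A, B)] is A's receivable from B,
    and payables[(B, A)] is B's payable to A.
    """
    # Include pairs recorded on only one side.
    pairs = set(receivables) | {(creditor, debtor) for debtor, creditor in payables}
    diffs = {}
    for creditor, debtor in sorted(pairs):
        diff = (receivables.get((creditor, debtor), ZERO)
                - payables.get((debtor, creditor), ZERO))
        if diff != 0:
            diffs[(creditor, debtor)] = diff
    return diffs


# Illustrative balances only.
receivables = {("A", "B"): Decimal("10000.00"), ("A", "C"): Decimal("2500.00")}
payables = {("B", "A"): Decimal("10000.00"), ("C", "A"): Decimal("2300.00"),
            ("C", "B"): Decimal("400.00")}

diffs = intercompany_differences(receivables, payables)
print(diffs)  # {('A', 'C'): Decimal('200.00'), ('B', 'C'): Decimal('-400.00')}
```

Here A and B agree, A and C differ by 200.00, and C carries a payable to B that B has not recorded as a receivable.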

## Reconciling Item Categorization

### Category 1: Timing Differences

Items that arise from normal processing timing and should clear without action:

- **Outstanding checks:** Checks issued and recorded in GL, pending bank clearance
- **Deposits in transit:** Deposits made and recorded in GL, pending bank credit
- **In-transit transactions:** Items posted in one system but pending interface to the other
- **Pending approvals:** Transactions awaiting approval to post in one system

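**Expected resolution:** These items should clear within the normal processing cycle (typically 1-5 business days, though outstanding checks can take longer because clearance depends on when the payee deposits them). No adjusting entry is needed.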

### Category 2: Adjustments Required

Items that require a journal entry to correct:

- **Unrecorded bank charges:** Bank fees, wire charges, returned item fees
- **Unrecorded interest:** Interest income or expense from bank/lender
- **Recording errors:** Wrong amount, wrong account, duplicates
- **Missing entries:** Transactions in one system with no corresponding entry in the other
- **Classification errors:** Correctly recorded but in the wrong account

**Action:** Prepare an adjusting journal entry to correct the GL or subledger.
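
As an illustration, an entry for unrecorded bank charges and interest income could be drafted as follows. This is a sketch in which the account names, function name, and amounts are assumptions; use your own chart of accounts.

```python
from decimal import Decimal

ZERO = Decimal("0.00")


def draft_bank_adjustment(bank_fees, interest_income):
    """Hypothetical helper: return (account, debit, credit) journal lines."""
    # Account names are placeholders, not a prescribed chart of accounts.
    return [
        ("Bank fees expense", bank_fees, ZERO),
        ("Cash", ZERO, bank_fees),  # fees reduce cash
        ("Cash", interest_income, ZERO),  # interest increases cash
        ("Interest income", ZERO, interest_income),
    ]


entry = draft_bank_adjustment(Decimal("50.00"), Decimal("120.00"))
debits = sum(debit for _, debit, _ in entry)
credits = sum(credit for _, _, credit in entry)
net_cash = sum(debit - credit for account, debit, credit in entry if account == "Cash")
print(debits, credits, net_cash)  # 170.00 170.00 70.00
```

Debits equal credits, and the net change in cash should match the GL-side adjustments on the bank reconciliation.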

### Category 3: Requires Investigation

Items that cannot be immediately explained:

- **Unidentified differences:** Variances with no obvious cause
- **Disputed items:** Amounts contested between parties
- **Aged outstanding items:** Items that have not cleared within expected timeframes
- **Recurring unexplained differences:** Same type of difference appearing each period

**Action:** Investigate root cause, document findings, escalate if unresolved.
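
The three categories can be sketched as a first-pass rule in which a timing item moves to Category 3 once it ages past its expected clearing window. The type labels, function name, and 30-day default window are assumptions, and the result is a starting point for human review.

```python
# Hypothetical type labels mirroring the Category 1 and 2 lists.
TIMING_TYPES = {"outstanding_check", "deposit_in_transit",
                "in_transit", "pending_approval"}
ADJUSTMENT_TYPES = {"bank_charge", "interest", "recording_error",
                    "missing_entry", "classification_error"}


def categorize(item_type, age_days, expected_clearing_days=30):
    """Return category 1, 2, or 3. The 30-day default is an assumption."""
    if item_type in TIMING_TYPES:
        # A timing item that has not cleared as expected needs investigation.
        return 1 if age_days <= expected_clearing_days else 3
    if item_type in ADJUSTMENT_TYPES:
        return 2
    # Any other type (unidentified, disputed, recurring) is investigated.
    return 3


print(categorize("outstanding_check", 4))   # 1
print(categorize("outstanding_check", 45))  # 3
print(categorize("bank_charge", 2))         # 2
print(categorize("disputed", 1))            # 3
```

Defaulting unrecognized types to Category 3 keeps an unexplained item from being treated as a timing difference.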

## Aging Analysis for Outstanding Items

Track the age of reconciling items to identify stale items requiring escalation:

| Age Bucket | Status | Action |
|-----------|--------|--------|
| 0-30 days | Current | Monitor — within normal processing cycle |
| 31-60 days | Aging | Investigate — follow up on why item has not cleared |
| 61-90 days | Overdue | Escalate — notify supervisor, document investigation |
| 90+ days | Stale | Escalate to management — potential write-off or adjustment needed |
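
The buckets can be sketched as a lookup on item age. This assumes age is counted in calendar days from the origination date and that day 90 still counts as Overdue, consistent with the "> 90 days" escalation trigger; the function name and dates are hypothetical.

```python
from datetime import date

# Inclusive upper bound in days for each status; anything older is Stale.
BUCKETS = [(30, "Current"), (60, "Aging"), (90, "Overdue")]


def aging_status(originated, as_of):
    """Hypothetical helper: return (age in calendar days, status)."""
    age = (as_of - originated).days
    if age < 0:
        raise ValueError("item originated after the as-of date")
    for upper_bound, status in BUCKETS:
        if age <= upper_bound:
            return age, status
    return age, "Stale"


as_of = date(2024, 3, 31)  # illustrative period end
print(aging_status(date(2024, 3, 1), as_of))    # (30, 'Current')
print(aging_status(date(2024, 1, 1), as_of))    # (90, 'Overdue')
print(aging_status(date(2023, 12, 31), as_of))  # (91, 'Stale')
```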

### Aging Report Format

| Item # | Description | Amount | Date Originated | Age (Days) | Category | Status | Owner |
|--------|-------------|--------|-----------------|------------|----------|--------|-------|
| 1      | [Detail]    | $X,XXX | [Date]          | XX         | [Type]   | [Status] | [Name] |

### Trending

Track reconciling item totals over time to identify growing balances:

- Compare total outstanding items to the prior period
- Flag if total reconciling items exceed the materiality threshold
- Flag if the number of items is growing period over period
- Identify recurring items that appear every period (may indicate a process issue)
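
These four checks can be sketched together. The sketch assumes at least two periods ordered oldest to newest, a stable key for each item across periods, and totals measured on absolute amounts; the names and figures are hypothetical.

```python
from decimal import Decimal


def trend_flags(periods, materiality):
    """Hypothetical helper: periods is a list of {item_key: amount}, oldest first."""
    # Assumption: absolute amounts, so offsetting items do not net away.
    totals = [sum(abs(amount) for amount in period.values()) for period in periods]
    return {
        "change_vs_prior": totals[-1] - totals[-2],
        "exceeds_materiality": totals[-1] > materiality,
        "count_growing": len(periods[-1]) > len(periods[-2]),
        # Keys present in every period supplied.
        "recurring": sorted(set.intersection(*(set(period) for period in periods))),
    }


# Illustrative data only.
periods = [
    {"fx-diff": Decimal("300"), "chk-101": Decimal("900")},
    {"fx-diff": Decimal("-350"), "chk-117": Decimal("1200")},
    {"fx-diff": Decimal("400"), "chk-130": Decimal("2000"), "fee-7": Decimal("-50")},
]
flags = trend_flags(periods, materiality=Decimal("2000"))
print(flags["change_vs_prior"], flags["recurring"])  # 900 ['fx-diff']
```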

## Escalation Thresholds

Define escalation triggers based on your organization's risk tolerance:

| Trigger | Threshold (Example) | Escalation |
|---------|---------------------|------------|
| Individual item amount | > $10,000 | Supervisor review |
| Individual item amount | > $50,000 | Controller review |
| Total reconciling items | > $100,000 | Controller review |
| Item age | > 60 days | Supervisor follow-up |
| Item age | > 90 days | Controller / management review |
| Unreconciled difference | Any amount | Cannot close — must resolve or document |
| Growing trend | 3+ consecutive periods | Process improvement investigation |

*Note: Set thresholds based on your organization's materiality level and risk appetite. The examples above are illustrative.*
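
A minimal sketch of these triggers, using the example thresholds from the table, separates item-level from account-level checks. It assumes item amounts are compared in absolute value, only the highest tier per trigger is reported, and "3+ consecutive periods" means three consecutive increases; the function names are hypothetical.

```python
from decimal import Decimal


def item_escalations(amount, age_days):
    """Hypothetical helper: escalations for a single reconciling item."""
    actions = []
    if abs(amount) > 50_000:
        actions.append("Controller review")
    elif abs(amount) > 10_000:
        actions.append("Supervisor review")
    if age_days > 90:
        actions.append("Controller / management review")
    elif age_days > 60:
        actions.append("Supervisor follow-up")
    return actions


def account_escalations(period_totals, unreconciled):
    """Hypothetical helper: period_totals runs oldest to newest."""
    actions = []
    if period_totals[-1] > 100_000:
        actions.append("Controller review")
    if unreconciled != 0:
        actions.append("Cannot close")
    # Assumption: three consecutive increases, which needs four data points.
    recent = period_totals[-4:]
    if len(recent) == 4 and all(b > a for a, b in zip(recent, recent[1:])):
        actions.append("Process improvement investigation")
    return actions


print(item_escalations(Decimal("-60000"), 75))
# ['Controller review', 'Supervisor follow-up']
print(account_escalations([40_000, 60_000, 80_000, 120_000], Decimal("0")))
# ['Controller review', 'Process improvement investigation']
```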

## Reconciliation Best Practices

1. **Timeliness:** Complete reconciliations by the close calendar deadline (typically 3-5 business days after period end)
2. **Completeness:** Reconcile all balance sheet accounts on a defined frequency (monthly for material accounts, quarterly for immaterial)
3. **Documentation:** Every reconciliation should include the preparer, reviewer, date, and a clear explanation of all reconciling items
4. **Segregation of duties:** The person who reconciles an account should not also process transactions in that account
5. **Follow-through:** Track open items to resolution instead of carrying them forward indefinitely
6. **Root cause analysis:** For recurring reconciling items, investigate and fix the underlying process issue
7. **Standardization:** Use consistent templates and procedures across all accounts
8. **Retention:** Maintain reconciliations and supporting detail per your organization's document retention policy
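
The documentation and segregation practices lend themselves to a simple pre-sign-off check. This sketch assumes a reconciliation is held as a dictionary; the field names, function name, and sample record are hypothetical.

```python
def signoff_issues(rec):
    """Hypothetical helper: list documentation and segregation gaps."""
    # Assumed fields: preparer, reviewer, date, items, processors.
    issues = [f"missing {field}" for field in ("preparer", "reviewer", "date")
              if not rec.get(field)]
    for item in rec.get("items", []):
        if not item.get("explanation"):
            issues.append(f"item {item['id']} has no explanation")
    # The preparer should not be among those who process the account's transactions.
    if rec.get("preparer") in rec.get("processors", []):
        issues.append("preparer also processes transactions")
    return issues


rec = {
    "preparer": "user_a",
    "reviewer": "",
    "date": "2024-04-03",
    "processors": ["user_a", "user_c"],
    "items": [{"id": 1, "explanation": "Deposit in transit"}, {"id": 2}],
}
print(signoff_issues(rec))
# ['missing reviewer', 'item 2 has no explanation', 'preparer also processes transactions']
```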
