---
name: sox-testing
description: Generate SOX sample selections, testing workpapers, and control assessments. Use when planning quarterly or annual SOX 404 testing, pulling a sample for a control (revenue, P2P, ITGC, close), building a testing workpaper template, or evaluating and classifying a control deficiency.
argument-hint: "<control area> [period]"
---

# SOX Compliance Testing

> If you see unfamiliar placeholders or need to check which tools are connected, see [CONNECTORS.md](../../CONNECTORS.md).

**Important**: This command assists with SOX compliance workflows but does not provide audit or legal advice. All testing workpapers and assessments should be reviewed by qualified financial professionals before use in audit documentation.

Generate sample selections, create testing workpapers, document control assessments, and provide testing templates for SOX 404 internal controls over financial reporting.

## Usage

```
/sox <control-area> <period>
```

### Arguments

- `control-area` — The control area to test:
  - `revenue-recognition` — Revenue cycle controls (order-to-cash)
  - `procure-to-pay` or `p2p` — Procurement and AP controls (purchase-to-pay)
  - `payroll` — Payroll processing and compensation controls
  - `financial-close` — Period-end close and reporting controls
  - `treasury` — Cash management and treasury controls
  - `fixed-assets` — Capital asset lifecycle controls
  - `inventory` — Inventory valuation and management controls
  - `itgc` — IT general controls (access, change management, operations)
  - `entity-level` — Entity-level and monitoring controls
  - `journal-entries` — Journal entry processing controls
  - Any specific control ID or name
- `period` — The testing period (e.g., `2024-Q4`, `2024`, `2024-H2`)

## Workflow

### 1. Identify Controls to Test

Based on the control area, identify the key controls. Present the control matrix:

| Control # | Control Description | Type | Frequency | Key/Non-Key | Risk | Assertion |
|-----------|-------------------|------|-----------|-------------|------|-----------|
| [ID]      | [Description]     | Manual/Automated/IT-Dependent Manual | Per-transaction/Daily/Weekly/Monthly/Quarterly/Annual | Key/Non-Key | High/Medium/Low | [CEAVOP] |

**Control types:**
- **Automated:** System-enforced controls with no manual intervention
- **Manual:** Controls performed by personnel, typically requiring judgment
- **IT-dependent manual:** Manual controls that rely on system-generated data

**Assertions (CEAVOP):**
- **C**ompleteness: All transactions that should be recorded are recorded
- **E**xistence/Occurrence: Recorded assets and liabilities exist, and recorded transactions actually occurred
- **A**ccuracy: Amounts are correctly recorded
- **V**aluation: Assets and liabilities are properly valued
- **O**bligations/Rights: The entity holds the rights to its assets, and its liabilities are its obligations
- **P**resentation/Disclosure: Items are properly classified and disclosed
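A minimal sketch of one way to hold the matrix as data and check which CEAVOP assertions no key control addresses. The `Control` class, `uncovered_assertions`, and the sample control IDs are hypothetical, not part of any connected tool.

```python
from dataclasses import dataclass

TYPES = {"Manual", "Automated", "IT-Dependent Manual"}
RISKS = {"High", "Medium", "Low"}
CEAVOP = "CEAVOP"


@dataclass(frozen=True)
class Control:
    """One row of the control matrix (hypothetical structure)."""
    control_id: str
    description: str
    control_type: str
    frequency: str
    is_key: bool
    risk: str
    assertions: str  # CEAVOP letters, e.g. "EA"

    def __post_init__(self):
        # Reject type, risk, or assertion values the matrix does not define.
        if self.control_type not in TYPES:
            raise ValueError(f"unknown control type: {self.control_type}")
        if self.risk not in RISKS:
            raise ValueError(f"unknown risk rating: {self.risk}")
        if not self.assertions or not set(self.assertions) <= set(CEAVOP):
            raise ValueError(f"invalid assertions: {self.assertions!r}")


def uncovered_assertions(controls):
    """Return CEAVOP letters that no key control addresses."""
    covered = {a for c in controls if c.is_key for a in c.assertions}
    return [a for a in CEAVOP if a not in covered]


# Hypothetical controls for illustration only.
matrix = [
    Control("P2P-01", "Three-way match", "Automated", "Per-transaction", True, "High", "EA"),
    Control("P2P-02", "AP reconciliation", "Manual", "Monthly", True, "Medium", "CO"),
    Control("P2P-03", "Spend report review", "Manual", "Quarterly", False, "Low", "P"),
]
gaps = uncovered_assertions(matrix)  # ["V", "P"]
```

A gap is a prompt for review rather than a finding, since not every assertion is relevant to every control area.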

### 2. Determine Sample Size

Set the sample size from the control's frequency, then use risk to choose a point within the range:

| Control Frequency | Population Size (approx.) | Recommended Sample |
|------------------|--------------------------|-------------------|
| Annual           | 1                        | 1 (test the instance) |
| Quarterly        | 4                        | 2 |
| Monthly          | 12                       | 2-4 (based on risk) |
| Weekly           | 52                       | 5-15 (based on risk) |
| Daily            | ~250                     | 20-40 (based on risk) |
| Per-transaction  | Varies                   | 25-60 (based on risk and volume) |

Adjust for:
- **Risk level:** Higher-risk controls require larger samples
- **Prior year results:** Controls with prior deficiencies need larger samples
- **Reliance:** Controls relied upon by external auditors may need larger samples
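The table and adjustments above can be sketched as a lookup. The low and high ends come from the table, and the moderate-risk sizes come from the sample size guidance in the audit-support skill; `sample_size` is a hypothetical helper, so substitute your own methodology where it differs.

```python
# (low, moderate, high) risk sample sizes for each control frequency.
SAMPLE_RANGES = {
    "annual": (1, 1, 1),
    "quarterly": (2, 2, 2),
    "monthly": (2, 3, 4),
    "weekly": (5, 8, 15),
    "daily": (20, 30, 40),
    "per-transaction": (25, 40, 60),
}


def sample_size(frequency, risk, population,
                prior_deficiency=False, auditor_reliance=False):
    """Suggest a sample size within the table's range (hypothetical helper)."""
    if risk not in ("low", "medium", "high"):
        raise ValueError(f"unknown risk rating: {risk}")
    low, moderate, high = SAMPLE_RANGES[frequency]
    if risk == "high" or prior_deficiency:
        size = high  # High risk or a prior deficiency needs a larger sample.
    elif risk == "medium" or auditor_reliance:
        size = moderate  # Auditor reliance may also need a larger sample.
    else:
        size = low
    # The sample can never exceed the number of occurrences available.
    return min(size, population)


weekly = sample_size("weekly", "medium", population=52)  # 8
```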

### 3. Generate Sample Selection

Select samples from the population using the appropriate method:

**Random selection** (default for transaction-level controls):
- Generate random numbers to select specific items from the population
- Ensure coverage across the full period
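A minimal sketch of random selection with a coverage check, assuming each population item has `ref` and `date` fields. The field names, helper names, seed, and data are hypothetical.

```python
import random
from datetime import date


def random_sample(population, n, seed):
    """Draw n distinct items; the same seed and input order give the same draw."""
    return random.Random(seed).sample(population, n)


def uncovered_months(population, sample):
    """List months that have activity but no sampled item."""
    def months(items):
        return {item["date"].strftime("%Y-%m") for item in items}
    return sorted(months(population) - months(sample))


# Hypothetical Q4 population: 90 invoices spread across Oct-Dec.
population = [
    {"ref": f"INV-{i:03d}", "date": date(2024, 10 + i % 3, 15)}
    for i in range(90)
]
sample = random_sample(population, n=25, seed=20241231)
missing = uncovered_months(population, sample)
```

Recording the seed in the workpaper lets a reviewer re-perform the selection against the same population listing.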

**Systematic selection** (for periodic controls):
- Select items at fixed intervals with a random start point
- Ensure representation across all sub-periods
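A minimal sketch of systematic selection, assuming the population is already sorted by date. The `systematic_sample` name and the weekly labels are hypothetical.

```python
import random


def systematic_sample(population, n, seed):
    """Pick n items at an interval of len(population) / n from a random start."""
    total = len(population)
    if not 0 < n <= total:
        raise ValueError("n must be between 1 and the population size")
    # offset / n is the random start, which always lies in the first interval.
    offset = random.Random(seed).randrange(total)
    # Integer arithmetic handles fractional intervals without float rounding.
    return [population[(offset + k * total) // n] for k in range(n)]


# Hypothetical weekly control: 13 picks from 52 weeks, one per 4-week block.
weeks = [f"2024-W{w:02d}" for w in range(1, 53)]
picks = systematic_sample(weeks, n=13, seed=7)
```

Because the interval spans the whole sorted list, the picks spread evenly across sub-periods instead of clustering.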

**Targeted selection** (supplement to random, for risk-based testing):
- Select items with specific risk characteristics (high dollar, unusual, period-end)
- Document rationale for targeted selections
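A minimal sketch of targeted selection that records the rationale alongside each item. The dollar threshold, the period-end window, the use of weekend posting as a stand-in for "unusual", and all names and data are assumptions.

```python
from datetime import date


def targeted_selections(population, period_end, high_dollar, window_days,
                        already_selected=frozenset()):
    """Return risk-flagged items not already sampled, each with its rationale."""
    picks = []
    for item in population:
        if item["ref"] in already_selected:
            continue  # Targeted items supplement the random sample.
        reasons = []
        if abs(item["amount"]) >= high_dollar:
            reasons.append("High dollar")
        if 0 <= (period_end - item["date"]).days < window_days:
            reasons.append("Period-end")
        if item["date"].weekday() >= 5:  # Assumption: weekend = unusual.
            reasons.append("Unusual (weekend posting)")
        if reasons:
            picks.append({**item, "basis": "; ".join(reasons)})
    return picks


# Hypothetical transactions and thresholds.
items = [
    {"ref": "A", "date": date(2024, 10, 15), "amount": 250_000},
    {"ref": "B", "date": date(2024, 11, 5), "amount": 1_200},
    {"ref": "C", "date": date(2024, 11, 16), "amount": 900},
    {"ref": "D", "date": date(2024, 12, 30), "amount": 4_000},
]
targeted = targeted_selections(items, date(2024, 12, 31),
                               high_dollar=100_000, window_days=5)
```

The `basis` value can feed the Selection Basis column of the sample listing.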

Present the sample:

```
SAMPLE SELECTION
Control: [Control ID] — [Description]
Period: [Testing period]
Population: [Count] items, $[Total value]
Sample size: [N] items
Selection method: [Random/Systematic/Targeted]

| Sample # | Transaction Date | Reference/ID | Amount | Selection Basis |
|----------|-----------------|--------------|--------|-----------------|
| 1        | [Date]          | [Ref]        | $X,XXX | Random          |
| 2        | [Date]          | [Ref]        | $X,XXX | Random          |
| ...      | ...             | ...          | ...    | ...             |
```

### 4. Create Testing Workpaper

Generate a testing template for each control:

```
SOX CONTROL TESTING WORKPAPER
==============================
Control #: [ID]
Control Description: [Full description of the control activity]
Control Owner: [Role/title — to be filled by tester]
Control Type: [Manual/Automated/IT-Dependent Manual]
Frequency: [How often the control operates]
Key Control: [Yes/No]
Relevant Assertion(s): [CEAVOP]
Testing Period: [Period]

TEST OBJECTIVE:
To determine whether [control description] operated effectively throughout the testing period.

TEST PROCEDURES:
1. [Step 1 — What to inspect, examine, or re-perform]
2. [Step 2 — What evidence to obtain]
3. [Step 3 — What to compare or verify]
4. [Step 4 — How to evaluate completeness of performance]
5. [Step 5 — How to assess timeliness of performance]

EXPECTED EVIDENCE:
- [Document type 1 — e.g., signed approval form]
- [Document type 2 — e.g., system screenshot showing review]
- [Document type 3 — e.g., reconciliation with preparer sign-off]

TEST RESULTS:

| Sample # | Ref | Procedure 1 | Procedure 2 | Procedure 3 | Result | Exception? | Notes |
|----------|-----|-------------|-------------|-------------|--------|------------|-------|
| 1        |     | Pass/Fail   | Pass/Fail   | Pass/Fail   | Pass/Fail | Y/N    |       |
| 2        |     | Pass/Fail   | Pass/Fail   | Pass/Fail   | Pass/Fail | Y/N    |       |

EXCEPTIONS NOTED:
| Sample # | Exception Description | Root Cause | Compensating Control | Impact |
|----------|----------------------|------------|---------------------|--------|
|          |                      |            |                     |        |

CONCLUSION:
[ ] Effective — Control operated effectively with no exceptions
[ ] Effective with exceptions — Control operated effectively; exceptions are isolated
[ ] Deficiency — Control did not operate effectively
[ ] Significant Deficiency — Deficiency is more than inconsequential
[ ] Material Weakness — Reasonable possibility of material misstatement not prevented/detected

Tested by: ________________  Date: ________
Reviewed by: _______________  Date: ________
```
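A minimal sketch of how the Result and Exception columns could be rolled up from per-procedure outcomes, assuming a sample fails when any procedure fails. The `roll_up` helper and the results shown are hypothetical.

```python
def roll_up(results):
    """Map {sample #: [Pass/Fail per procedure]} to result rows and an exception rate."""
    if not results:
        raise ValueError("no samples tested")
    rows = []
    for sample_no, outcomes in results.items():
        if not outcomes or set(outcomes) - {"Pass", "Fail"}:
            raise ValueError(f"sample {sample_no} has incomplete results")
        failed = [i for i, o in enumerate(outcomes, start=1) if o == "Fail"]
        rows.append({
            "sample": sample_no,
            # Assumption: one failed procedure fails the whole sample.
            "result": "Fail" if failed else "Pass",
            "exception": "Y" if failed else "N",
            "failed_procedures": failed,
        })
    exceptions = sum(row["exception"] == "Y" for row in rows)
    return rows, exceptions / len(rows)


# Hypothetical results for four samples.
rows, exception_rate = roll_up({
    1: ["Pass", "Pass", "Pass"],
    2: ["Pass", "Fail", "Pass"],
    3: ["Pass", "Pass", "Pass"],
    4: ["Pass", "Pass", "Pass"],
})  # exception_rate == 0.25
```

The sketch stops at the exception rate on purpose: choosing a conclusion also depends on root cause and compensating controls, which the tester documents.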

### 5. Provide Common Control Templates

Based on the control area, provide pre-built test step templates:

**Revenue Recognition:**
- Verify sales order approval and authorization
- Confirm delivery/performance evidence
- Test revenue recognition timing against contract terms
- Verify pricing accuracy to contract/price list
- Test credit memo approval and validity
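The delivery, timing, and pricing steps could be re-performed roughly as follows. This sketch assumes revenue is recognized at a point in time on delivery, which will not hold for every contract; the field names and data are hypothetical.

```python
from datetime import date
from decimal import Decimal


def revenue_exceptions(line, contract_price):
    """Return exceptions for one invoice line (hypothetical fields)."""
    issues = []
    delivered, recognized = line["delivered"], line["recognized"]
    if delivered is None:
        issues.append("No delivery/performance evidence")
    elif recognized < delivered:
        # Assumption: the contract terms tie recognition to delivery.
        issues.append("Recognized before delivery")
    elif (recognized.year, recognized.month) != (delivered.year, delivered.month):
        issues.append("Recognized in a later month than delivery")
    if line["unit_price"] != contract_price:
        issues.append("Price does not agree to contract")
    return issues


# Hypothetical line booked in December but delivered in January.
line = {
    "unit_price": Decimal("99.00"),
    "recognized": date(2024, 12, 31),
    "delivered": date(2025, 1, 3),
}
found = revenue_exceptions(line, Decimal("99.00"))  # ["Recognized before delivery"]
```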

**Procure to Pay:**
- Verify purchase order approval and authorization limits
- Confirm three-way match (PO, receipt, invoice)
- Test vendor master data change controls
- Verify payment approval and segregation of duties
- Test duplicate payment prevention controls
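A minimal sketch of re-performing the three-way match and scanning for duplicate payments. The 2% price tolerance, the duplicate key (vendor, normalized invoice number, amount), and all field names are assumptions to replace with the control's actual parameters.

```python
import re
from collections import defaultdict
from decimal import Decimal


def three_way_match(po, receipt, invoice, tolerance=Decimal("0.02")):
    """Compare PO, receipt, and invoice; return a list of mismatches."""
    issues = []
    if receipt["qty"] > po["qty"]:
        issues.append("Received more than ordered")
    if invoice["qty"] > receipt["qty"]:
        issues.append("Billed more than received")
    # Assumption: price may differ from the PO by up to the tolerance.
    if abs(invoice["price"] - po["price"]) > po["price"] * tolerance:
        issues.append("Price outside tolerance")
    return issues


def possible_duplicates(payments):
    """Group payment IDs that share vendor, invoice number, and amount."""
    groups = defaultdict(list)
    for p in payments:
        # Ignore case and punctuation so "inv-100" matches "INV 100".
        number = re.sub(r"[^A-Z0-9]", "", p["invoice_no"].upper())
        groups[(p["vendor"], number, p["amount"])].append(p["id"])
    return [ids for ids in groups.values() if len(ids) > 1]


# Hypothetical documents.
mismatches = three_way_match(
    po={"qty": 100, "price": Decimal("10.00")},
    receipt={"qty": 90},
    invoice={"qty": 100, "price": Decimal("10.10")},
)  # ["Billed more than received"]
```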

**Financial Close:**
- Verify account reconciliation completeness and timeliness
- Test journal entry approval and segregation of duties
- Verify management review of financial statements
- Test consolidation and elimination entries
- Verify disclosure checklist completion
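A minimal sketch of the journal entry approval and segregation-of-duties step, assuming the control requires an independent approval on or before the posting date. The field names, entry IDs, and user names are hypothetical.

```python
from datetime import date


def journal_entry_exceptions(entries):
    """Return {entry ID: [exceptions]} for entries that fail the checks."""
    exceptions = {}
    for je in entries:
        issues = []
        if not je["approver"] or je["approved"] is None:
            issues.append("No approval evidence")
        else:
            if je["approver"].lower() == je["preparer"].lower():
                issues.append("Preparer approved own entry")
            # Assumption: approval must not come after posting.
            if je["approved"] > je["posted"]:
                issues.append("Approved after posting")
        if issues:
            exceptions[je["id"]] = issues
    return exceptions


# Hypothetical entries.
entries = [
    {"id": "JE-1", "preparer": "amy", "approver": "raj",
     "approved": date(2024, 12, 30), "posted": date(2024, 12, 31)},
    {"id": "JE-2", "preparer": "amy", "approver": "AMY",
     "approved": date(2024, 12, 31), "posted": date(2024, 12, 31)},
    {"id": "JE-3", "preparer": "lee", "approver": None,
     "approved": None, "posted": date(2024, 12, 31)},
]
je_exceptions = journal_entry_exceptions(entries)
```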

**ITGC:**
- Test user access provisioning and de-provisioning
- Verify privileged access reviews
- Test change management approval and testing
- Verify batch job monitoring and exception handling
- Test backup and recovery procedures
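A minimal sketch of the de-provisioning test, comparing an HR termination list to system account records. The three-calendar-day removal window, the data layout, and the user names are assumptions; use the timeframe in the company's access policy.

```python
from datetime import date


def deprovisioning_exceptions(terminations, accounts, as_of, allowed_days=3):
    """Return {user: days of access after termination} beyond the allowed window.

    terminations maps user -> termination date.
    accounts maps user -> date disabled, or None if still active.
    """
    exceptions = {}
    for user, terminated in terminations.items():
        if user not in accounts:
            continue  # No account on this system, so nothing to remove.
        # Accounts that are still active accrue days up to the test date.
        access_ended = accounts[user] or as_of
        days = (access_ended - terminated).days
        if days > allowed_days:  # Assumption: window is in calendar days.
            exceptions[user] = days
    return exceptions


# Hypothetical extracts.
late_removals = deprovisioning_exceptions(
    terminations={"amy": date(2024, 11, 1), "raj": date(2024, 12, 1)},
    accounts={"amy": date(2024, 11, 2), "raj": None},
    as_of=date(2024, 12, 31),
)  # {"raj": 30}
```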

### 6. Document Control Assessment

Classify any identified deficiencies:

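**Deficiency:** The design or operation of a control does not allow management or employees, in the normal course of performing their assigned functions, to prevent or detect misstatements on a timely basis. To gauge severity, consider: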
- Likelihood of misstatement
- Magnitude of potential misstatement
- Whether compensating controls exist

**Significant Deficiency:** A deficiency (or combination of deficiencies) that is less severe than a material weakness but important enough to merit attention by those responsible for oversight of financial reporting.

**Material Weakness:** A deficiency (or combination of deficiencies) such that there is a reasonable possibility that a material misstatement of the annual or interim financial statements will not be prevented or detected on a timely basis.
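The three definitions can be read as a decision order, sketched here under simplifying assumptions: related deficiencies are combined by summing their potential misstatements, materiality is a single dollar amount, and the judgment calls arrive as yes/no inputs. The `suggest_classification` helper and the figures are hypothetical.

```python
def suggest_classification(potential_misstatements, materiality, *,
                           reasonably_possible,
                           effective_compensating_control,
                           merits_oversight_attention):
    """Suggest a severity for one deficiency or a related combination."""
    # Assumption: related deficiencies aggregate by simple sum.
    magnitude = sum(abs(amount) for amount in potential_misstatements)
    if (reasonably_possible and magnitude >= materiality
            and not effective_compensating_control):
        return "Material Weakness"
    if merits_oversight_attention:
        return "Significant Deficiency"
    # Compensating controls can reduce severity but the deficiency remains.
    return "Deficiency"


# Hypothetical: two deficiencies, each below materiality, exceed it together.
severity = suggest_classification(
    [600_000, 500_000], materiality=1_000_000,
    reasonably_possible=True,
    effective_compensating_control=False,
    merits_oversight_attention=True,
)  # "Material Weakness"
```

The magnitude is the misstatement that could occur, not the error actually found, and qualitative factors can override the suggested result.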

### 7. Output

Provide:
1. Control matrix for the selected area
2. Sample selections with methodology documentation
3. Testing workpaper templates with pre-populated test steps
4. Results documentation template
5. Deficiency evaluation framework (if exceptions are identified)
6. Suggested remediation actions for any noted deficiencies
