---
name: variance-analysis
description: Decompose financial variances into drivers with narrative explanations and waterfall analysis. Use when analyzing budget vs. actual, period-over-period changes, revenue or expense variances, or preparing variance commentary for leadership.
argument-hint: "<line item> <period> vs <comparison>"
---

# Variance Analysis

**Important**: This skill assists with variance analysis workflows but does not provide financial advice. All analyses should be reviewed by qualified financial professionals before use in reporting.

This skill covers variance decomposition techniques, materiality thresholds, narrative generation, waterfall chart methodology, and budget vs actual vs forecast comparisons.

## Variance Decomposition Techniques

### Price / Volume Decomposition

The most fundamental variance decomposition, used for revenue, cost of goods sold, and any other metric that can be expressed as Price x Volume.

**Formula:**
```
Total Variance = Actual - Budget (or Prior)

Volume Effect  = (Actual Volume - Budget Volume) x Budget Price
Price Effect   = (Actual Price - Budget Price) x Actual Volume
Mix Effect     = Residual (interaction term), or allocated proportionally

Verification:  Volume Effect + Price Effect = Total Variance
               (when mix is embedded in the price/volume terms)
```

**Three-way decomposition (separating mix):**
```
Volume Effect = (Actual Volume - Budget Volume) x Budget Price x Budget Mix
Price Effect  = (Actual Price - Budget Price) x Budget Volume x Actual Mix
Mix Effect    = Budget Price x Budget Volume x (Actual Mix - Budget Mix)
```
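
A minimal sketch of a three-way split that reconciles exactly, assuming a sequential convention: volume is valued at budget mix and budget price, mix at actual total volume and budget price, and price at actual units. The function name `price_volume_mix`, the input layout, and the two-product figures are hypothetical.

```python
def price_volume_mix(budget, actual):
    """Split a revenue variance into volume, mix, and price effects.

    Assumed layout: {product: (units, price)}, same keys in both dicts.
    """
    bud_total = sum(units for units, _ in budget.values())
    act_total = sum(units for units, _ in actual.values())
    volume = mix = price = 0.0
    for product, (bud_units, bud_price) in budget.items():
        act_units, act_price = actual[product]
        bud_share = bud_units / bud_total
        act_share = act_units / act_total
        # Change in total units, holding mix and price at budget
        volume += (act_total - bud_total) * bud_share * bud_price
        # Shift in unit share at actual total volume, holding price at budget
        mix += act_total * (act_share - bud_share) * bud_price
        # Price change applied to the units actually sold
        price += (act_price - bud_price) * act_units
    return {"volume": volume, "mix": mix, "price": price}


# Hypothetical data: budget revenue 80,000, actual revenue 83,160
budget = {"A": (500, 100.0), "B": (500, 60.0)}
actual = {"A": (440, 102.0), "B": (660, 58.0)}
effects = price_volume_mix(budget, actual)
print({name: round(value, 2) for name, value in effects.items()})
# {'volume': 8000.0, 'mix': -4400.0, 'price': -440.0}
```

The three effects net to +3,160, the full variance. Other orderings also reconcile but assign the interaction terms differently, so pick one convention and apply it consistently.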

**Example — Revenue variance:**
- Budget: 10,000 units at $50 = $500,000
- Actual: 11,000 units at $48 = $528,000
- Total variance: +$28,000 favorable
  - Volume effect: +1,000 units x $50 = +$50,000 (favorable: sold more units)
  - Price effect: -$2 x 11,000 units = -$22,000 (unfavorable: lower average selling price)
  - Net: +$28,000
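
The revenue example can be reproduced with a short sketch of the two-way split. The figures come from the example; the function name `price_volume` and its parameters are hypothetical.

```python
def price_volume(bud_units, bud_price, act_units, act_price):
    """Hypothetical helper: return (volume_effect, price_effect)."""
    # Extra or missing units, valued at the budget price
    volume_effect = (act_units - bud_units) * bud_price
    # Price change, applied to actual units so no residual is left
    price_effect = (act_price - bud_price) * act_units
    return volume_effect, price_effect


volume, price = price_volume(10_000, 50, 11_000, 48)
print(volume, price, volume + price)  # 50000 -22000 28000
```

Measuring the price effect at budget volume instead would give -$20,000 and leave a separate -$2,000 interaction term (-$2 x 1,000 extra units).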

### Rate / Mix Decomposition

Used when analyzing blended rates across segments with different unit economics.

**Formula:**
```
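Rate Effect = Sum of (Actual Volume_i x (Actual Rate_i - Budget Rate_i))
Mix Effect  = Sum of (Budget Rate_i x (Actual Volume_i - Expected Volume_i at Budget Mix))

where Expected Volume_i at Budget Mix = Actual Total Volume x Budget Mix_i

Verification:  (Rate Effect + Mix Effect) / Actual Total Volume
               = Actual Blended Rate - Budget Blended Rate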
```

**Example — Gross margin variance:**
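- Product A: 60% margin, Product B: 40% margin (same in budget and actual, so the rate effect is zero)
- Budget revenue mix: 50% A, 50% B → Blended margin 50% (0.5 x 60% + 0.5 x 40%)
- Actual revenue mix: 40% A, 60% B → Blended margin 48% (0.4 x 60% + 0.6 x 40%)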
- Mix effect explains 2pp of margin compression
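
A minimal sketch of the rate/mix split expressed in percentage points, assuming each segment is described by its share of revenue (shares sum to 1) and its margin rate. The function name `rate_mix` and the input layout are hypothetical; the figures are from the gross margin example.

```python
def rate_mix(budget, actual):
    """Return (rate_effect, mix_effect) on the blended rate.

    Assumed layout: {segment: (revenue_share, rate)}, shares sum to 1.
    """
    rate_effect = mix_effect = 0.0
    for segment, (bud_share, bud_rate) in budget.items():
        act_share, act_rate = actual[segment]
        # Change in the segment's own rate, weighted by actual share
        rate_effect += act_share * (act_rate - bud_rate)
        # Change in the segment's share, valued at the budget rate
        mix_effect += bud_rate * (act_share - bud_share)
    return rate_effect, mix_effect


budget = {"A": (0.50, 0.60), "B": (0.50, 0.40)}
actual = {"A": (0.40, 0.60), "B": (0.60, 0.40)}
rate, mix = rate_mix(budget, actual)
print(f"rate {rate * 100:+.1f}pp, mix {mix * 100:+.1f}pp")  # rate +0.0pp, mix -2.0pp
```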

### Headcount / Compensation Decomposition

Used for analyzing payroll and people-cost variances.

```
Total Comp Variance = Actual Compensation - Budget Compensation

Decompose into:
1. Headcount variance    = (Actual HC - Budget HC) x Budget Avg Comp
2. Rate variance         = (Actual Avg Comp - Budget Avg Comp) x Budget HC
3. Mix variance          = Difference due to level/department mix shift
4. Timing variance       = Hiring earlier/later than planned (partial-period effect)
5. Attrition impact      = Savings from unplanned departures (partially offset by backfill costs)
```
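
One way to separate headcount, level mix, and pay rate so they sum to the total is sketched here, assuming headcount and average compensation are available by level and the rate effect is measured at actual headcount. Timing and attrition are omitted because they need hire and exit dates. The function name `comp_variance` and all figures are hypothetical.

```python
def comp_variance(budget, actual):
    """Split a compensation variance into headcount, mix, and rate.

    Assumed layout: {level: (headcount, avg_comp)}, same keys in both dicts.
    """
    bud_hc = sum(hc for hc, _ in budget.values())
    act_hc = sum(hc for hc, _ in actual.values())
    bud_avg = sum(hc * comp for hc, comp in budget.values()) / bud_hc

    # More or fewer people overall, valued at the budget average
    headcount = (act_hc - bud_hc) * bud_avg
    # Actual staff at budget pay by level, versus the same total at the budget average
    at_budget_pay = sum(actual[level][0] * comp for level, (_, comp) in budget.items())
    mix = at_budget_pay - act_hc * bud_avg
    # Pay change within each level, applied to actual headcount
    rate = sum(hc * (comp - budget[level][1]) for level, (hc, comp) in actual.items())
    return {"headcount": headcount, "mix": mix, "rate": rate}


# Hypothetical figures in $K: budget 11,000, actual 12,468
budget = {"IC": (80, 100), "Manager": (20, 150)}
actual = {"IC": (84, 102), "Manager": (26, 150)}
print(comp_variance(budget, actual))
# {'headcount': 1100.0, 'mix': 200.0, 'rate': 168}
```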

### Spend Category Decomposition

Used for operating expense analysis when price/volume is not applicable.

```
Total OpEx Variance = Actual OpEx - Budget OpEx

Decompose by:
1. Headcount-driven costs    (salaries, benefits, payroll taxes, recruiting)
2. Volume-driven costs       (hosting, transaction fees, commissions, shipping)
3. Discretionary spend       (travel, events, professional services, marketing programs)
4. Contractual/fixed costs   (rent, insurance, software licenses, subscriptions)
5. One-time / non-recurring  (severance, legal settlements, write-offs, project costs)
6. Timing / phasing          (spend shifted between periods vs plan)
```
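
A minimal sketch of rolling account-level variances up to spend categories, assuming each account maps to exactly one category. The account names, mapping, amounts, and the `variance_by_category` helper are hypothetical.

```python
from collections import defaultdict


def variance_by_category(lines, category_of):
    """Sum (actual - budget) per category; lines are (account, budget, actual)."""
    totals = defaultdict(int)
    for account, budget, actual in lines:
        # Unmapped accounts get their own bucket so the total still reconciles
        totals[category_of.get(account, "Unmapped")] += actual - budget
    return dict(totals)


# Hypothetical accounts and amounts in $K
category_of = {
    "Salaries": "Headcount-driven",
    "Hosting": "Volume-driven",
    "Travel": "Discretionary",
    "Severance": "One-time",
}
lines = [("Salaries", 500, 520), ("Hosting", 120, 135), ("Travel", 40, 28), ("Severance", 0, 25)]
print(variance_by_category(lines, category_of))
# {'Headcount-driven': 20, 'Volume-driven': 15, 'Discretionary': -12, 'One-time': 25}
```

Positive amounts are overspend (unfavorable). Timing usually cuts across accounts, so it tends to need a manual reclassification rather than an account mapping.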

## Materiality Thresholds and Investigation Triggers

### Setting Thresholds

Materiality thresholds determine which variances require investigation and narrative explanation. Set thresholds based on:

1. **Financial statement materiality:** Typically 1-5% of a key benchmark (revenue, total assets, net income)
2. **Line item size:** Larger line items warrant lower percentage thresholds
3. **Volatility:** More volatile line items may need higher thresholds to avoid noise
4. **Management attention:** What level of variance would change a decision?

### Recommended Threshold Framework

| Comparison Type | Dollar Threshold | Percentage Threshold | Trigger |
|----------------|-----------------|---------------------|---------|
| Actual vs Budget | Organization-specific | 10% | Either exceeded |
| Actual vs Prior Period | Organization-specific | 15% | Either exceeded |
| Actual vs Forecast | Organization-specific | 5% | Either exceeded |
| Sequential (MoM) | Organization-specific | 20% | Either exceeded |

*Set dollar thresholds based on your organization's size. Common practice: 0.5%-1% of revenue for income statement items.*
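
The "either exceeded" trigger can be sketched as follows, using the percentage thresholds from the table. The dictionary keys, the `needs_investigation` function, the $10M revenue base, and the treatment of a zero comparison base are assumptions for illustration.

```python
# Percentages from the threshold table; key names are hypothetical
PCT_THRESHOLDS = {"budget": 0.10, "prior_period": 0.15, "forecast": 0.05, "sequential": 0.20}


def needs_investigation(actual, base, comparison, dollar_threshold):
    """Return True if either the dollar or the percentage threshold is exceeded."""
    variance = abs(actual - base)
    if variance > dollar_threshold:
        return True
    if base == 0:
        # Assumption: any movement from a zero base is flagged (percentage is undefined)
        return variance != 0
    return variance / abs(base) > PCT_THRESHOLDS[comparison]


dollar_threshold = 0.005 * 10_000_000  # assumed 0.5% of $10M revenue
print(needs_investigation(10_550_000, 10_000_000, "budget", dollar_threshold))  # True (dollar)
print(needs_investigation(112_000, 100_000, "budget", dollar_threshold))        # True (percentage)
print(needs_investigation(104_000, 100_000, "forecast", dollar_threshold))      # False
```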

### Investigation Priority

When multiple variances exceed thresholds, prioritize investigation by:

1. **Largest absolute dollar variance** — biggest P&L impact
2. **Largest percentage variance** — may indicate process issue or error
3. **Unexpected direction** — variance opposite to trend or expectation
4. **New variance** — item that was on track and is now off
5. **Cumulative/trending variance** — growing each period
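
One possible reading of this ranking treats each criterion as a tie-breaker for the one before it. Exact amounts rarely tie, so this sketch groups dollar and percentage sizes into bands first. The `Variance` record, the band widths, and the sample items are all hypothetical.

```python
from dataclasses import dataclass


@dataclass
class Variance:
    """Hypothetical record for one flagged line item (amounts in $K)."""
    name: str
    amount: float
    base: float
    unexpected: bool = False
    new: bool = False
    trending: bool = False


def priority_key(item, dollar_band=50, pct_band=10):
    """Build a sort key; band widths are assumed values, not a standard."""
    dollar_bucket = abs(item.amount) // dollar_band
    # A zero base has no percentage, so rank it highest within its dollar band
    pct_bucket = (100 * abs(item.amount) / abs(item.base)) // pct_band if item.base else float("inf")
    return (dollar_bucket, pct_bucket, item.unexpected, item.new, item.trending)


items = [
    Variance("Hosting", 60, 1_000),
    Variance("Legal", 55, 200),
    Variance("Revenue", -300, 10_000),
    Variance("Travel", -70, 900, unexpected=True),
]
ranked = sorted(items, key=priority_key, reverse=True)
print([item.name for item in ranked])  # ['Revenue', 'Legal', 'Travel', 'Hosting']
```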

## Narrative Generation for Variance Explanations

### Structure for Each Variance Narrative

```
[Line Item]: [Favorable/Unfavorable] variance of $[amount] ([percentage]%)
vs [comparison basis] for [period]

Driver: [Primary driver description]
[2-3 sentences explaining the business reason for the variance, with specific
quantification of contributing factors]

Outlook: [One-time / Expected to continue / Improving / Deteriorating]
Action: [None required / Monitor / Investigate further / Update forecast]
```
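
A minimal sketch that fills in the numeric headline of this template, assuming higher-than-plan is favorable for revenue lines and unfavorable for cost lines. The `headline` function and its `is_cost` flag are hypothetical; the driver, outlook, and action text still require human judgment.

```python
def headline(line_item, actual, base, basis, period, is_cost=False):
    """Hypothetical helper: format the first two lines of a variance narrative."""
    variance = actual - base
    # Direction flips for cost lines: spending less than plan is favorable
    favorable = variance <= 0 if is_cost else variance >= 0
    label = "Favorable" if favorable else "Unfavorable"
    pct = 100 * abs(variance) / abs(base)  # assumes a non-zero base
    return (
        f"{line_item}: {label} variance of ${abs(variance):,.0f} ({pct:.1f}%)\n"
        f"vs {basis} for {period}"
    )


print(headline("Revenue", 528_000, 500_000, "budget", "Q4"))
# Revenue: Favorable variance of $28,000 (5.6%)
# vs budget for Q4
```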

### Narrative Quality Checklist

Good variance narratives should be:

- [ ] **Specific:** Names the actual driver, not just "higher than expected"
- [ ] **Quantified:** Includes dollar and percentage impact of each driver
- [ ] **Causal:** Explains WHY it happened, not just WHAT happened
- [ ] **Forward-looking:** States whether the variance is expected to continue
- [ ] **Actionable:** Identifies any required follow-up or decision
- [ ] **Concise:** 2-4 sentences, not a paragraph of filler

### Common Narrative Anti-Patterns to Avoid

- "Revenue was higher than budget due to higher revenue" (circular — no actual explanation)
- "Expenses were elevated this period" (vague — which expenses? why?)
- "Timing" without specifying what was early/late and when it will normalize
- "One-time" without explaining what the item was
- "Various small items" for a material variance (must decompose further)
- Focusing only on the largest driver and ignoring offsetting items

## Waterfall Chart Methodology

### Concept

A waterfall (or bridge) chart shows how a starting value becomes an ending value through a series of positive and negative contributors. Use it to visualize a variance decomposition.

### Data Structure

```
Starting value:  [Base/Budget/Prior period amount]
Drivers:         [List of contributing factors with signed amounts]
Ending value:    [Actual/Current period amount]

Verification:    Starting value + Sum of all drivers = Ending value
```

### Text-Based Waterfall Format

When a charting tool is not available, present as a text waterfall:

```
WATERFALL: Revenue — Q4 Actual vs Q4 Budget

Q4 Budget Revenue                                   $10,000K
  |
  |--[+] Volume growth (new customers)                +$800K
  |--[+] Expansion revenue (existing customers)       +$400K
  |--[-] Price reductions / discounting               -$200K
  |--[-] Churn / contraction                          -$350K
  |--[+] FX tailwind                                   +$50K
  |--[-] Timing (deals slipped to Q1)                 -$150K
  |
Q4 Actual Revenue                                   $10,550K

Net Variance: +$550K (+5.5% favorable)
```
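
A sketch of generating the body of this text format programmatically, with the reconciliation check run before anything is printed. It assumes integer amounts in $K; the `text_waterfall` function and the column widths are hypothetical.

```python
def text_waterfall(start_label, start, drivers, end_label, end, width=50):
    """Render a text bridge; drivers is a list of (name, signed amount in $K)."""
    # Refuse to render a bridge that does not reconcile
    if start + sum(amount for _, amount in drivers) != end:
        raise ValueError("start + drivers does not equal end")

    def row(label, value):
        # Left-align the label, right-align the amount (assumed widths)
        return f"{label:<{width}}{value:>10}"

    def signed(amount):
        return f"{'+' if amount >= 0 else '-'}${abs(amount):,}K"

    lines = [row(start_label, f"${start:,}K"), "  |"]
    for name, amount in drivers:
        marker = "+" if amount >= 0 else "-"
        lines.append(row(f"  |--[{marker}] {name}", signed(amount)))
    net = end - start
    lines += ["  |", row(end_label, f"${end:,}K"), ""]
    lines.append(f"Net Variance: {signed(net)} ({net / start:+.1%})")
    return "\n".join(lines)


drivers = [
    ("Volume growth (new customers)", 800),
    ("Expansion revenue (existing customers)", 400),
    ("Price reductions / discounting", -200),
    ("Churn / contraction", -350),
    ("FX tailwind", 50),
    ("Timing (deals slipped to Q1)", -150),
]
print(text_waterfall("Q4 Budget Revenue", 10_000, drivers, "Q4 Actual Revenue", 10_550))
```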

### Bridge Reconciliation Table

Complement the waterfall with a reconciliation table:

| Driver | Amount | % of Variance | Cumulative |
|--------|--------|---------------|------------|
| Volume growth | +$800K | 145% | +$800K |
| Expansion revenue | +$400K | 73% | +$1,200K |
| Price reductions | -$200K | -36% | +$1,000K |
| Churn / contraction | -$350K | -64% | +$650K |
| FX tailwind | +$50K | 9% | +$700K |
| Timing (deal slippage) | -$150K | -27% | +$550K |
| **Total variance** | **+$550K** | **100%** | |

*Note: Percentages can exceed 100% for individual drivers when there are offsetting items.*
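
The percentage and cumulative columns can be derived from the signed amounts alone, as in this sketch. The amounts are from the table; the `bridge_rows` helper is hypothetical and assumes a non-zero total variance.

```python
from itertools import accumulate


def bridge_rows(drivers):
    """Hypothetical helper: return (name, amount, pct_of_variance, cumulative) rows."""
    amounts = [amount for _, amount in drivers]
    total = sum(amounts)  # assumed non-zero
    # accumulate() yields the running total after each driver
    return [
        (name, amount, round(100 * amount / total), running)
        for (name, amount), running in zip(drivers, accumulate(amounts))
    ]


drivers = [("Volume growth", 800), ("Expansion revenue", 400), ("Price reductions", -200),
           ("Churn / contraction", -350), ("FX tailwind", 50), ("Timing (deal slippage)", -150)]
rows = bridge_rows(drivers)
print([pct for _, _, pct, _ in rows])  # [145, 73, -36, -64, 9, -27]
print([cum for _, _, _, cum in rows])  # [800, 1200, 1000, 650, 700, 550]
```

Rounded percentages will not always sum to exactly 100%, and they lose meaning as the net variance approaches zero.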

### Waterfall Best Practices

1. Order drivers from largest positive to largest negative (or in logical business sequence)
2. Keep to 5-8 drivers maximum — aggregate smaller items into "Other"
3. Verify the waterfall reconciles (start + drivers = end)
4. Color-code: green for favorable, red for unfavorable (in visual charts)
5. Label each bar with both the amount and a brief description
6. Include a "Total Variance" summary bar
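
Practices 1 through 3 (ordering, capping the driver count, reconciling) can be sketched together. The `prepare_drivers` function is hypothetical, and placing "Other" last is an assumed presentation choice.

```python
def prepare_drivers(drivers, max_drivers=8):
    """Cap the driver count, roll the rest into "Other", and order the result."""
    if len(drivers) <= max_drivers:
        kept, rest = list(drivers), []
    else:
        # Keep the largest drivers by magnitude, reserving one slot for "Other"
        by_size = sorted(drivers, key=lambda d: abs(d[1]), reverse=True)
        kept, rest = by_size[:max_drivers - 1], by_size[max_drivers - 1:]
    # Largest positive first, largest negative last
    result = sorted(kept, key=lambda d: d[1], reverse=True)
    if rest:
        result.append(("Other", sum(amount for _, amount in rest)))  # assumed: shown last
    # Aggregation must not change the net variance
    assert sum(a for _, a in result) == sum(a for _, a in drivers)
    return result


drivers = [("Volume growth", 800), ("Expansion revenue", 400), ("Price reductions", -200),
           ("Churn / contraction", -350), ("FX tailwind", 50), ("Timing", -150)]
prepared = prepare_drivers(drivers, max_drivers=5)
print([amount for _, amount in prepared])  # [800, 400, -200, -350, -100]
```

Because "Other" nets offsetting items (+$50K and -$150K here), check that no component is individually material before aggregating it.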

## Budget vs Actual vs Forecast Comparisons

### Three-Way Comparison Framework

| Metric | Budget | Forecast | Actual | Bud Var ($) | Bud Var (%) | Fcast Var ($) | Fcast Var (%) |
|--------|--------|----------|--------|-------------|-------------|---------------|---------------|
| Revenue | $X | $X | $X | $X | X% | $X | X% |
| COGS | $X | $X | $X | $X | X% | $X | X% |
| Gross Profit | $X | $X | $X | $X | X% | $X | X% |
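
A minimal sketch of computing the four variance columns, assuming a sign convention where positive always means favorable (so cost variances are flipped). The `variance_columns` function and the sample amounts are hypothetical.

```python
def variance_columns(budget, forecast, actual, is_cost=False):
    """Return (bud_var, bud_pct, fcast_var, fcast_pct); positive = favorable (assumed)."""
    sign = -1 if is_cost else 1  # overspending on a cost line is unfavorable
    bud_var = sign * (actual - budget)
    fcast_var = sign * (actual - forecast)
    return (
        bud_var, round(100 * bud_var / abs(budget), 1),
        fcast_var, round(100 * fcast_var / abs(forecast), 1),
    )


# Hypothetical amounts in $K
print(variance_columns(10_000, 10_400, 10_550))             # (550, 5.5, 150, 1.4)
print(variance_columns(4_000, 4_200, 4_300, is_cost=True))  # (-300, -7.5, -100, -2.4)
print(variance_columns(6_000, 6_200, 6_250))                # (250, 4.2, 50, 0.8)
```

Under this convention the revenue and COGS dollar variances add directly to the gross profit variance (550 - 300 = 250), which gives a quick cross-check.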

### When to Use Each Comparison

- **Actual vs Budget:** Annual performance measurement, compensation decisions, board reporting. Budget is set at the beginning of the year and typically not changed.
- **Actual vs Forecast:** Operational management, identifying emerging issues. Forecast is updated periodically (monthly or quarterly) to reflect current expectations.
- **Forecast vs Budget:** Understanding how expectations have changed since planning. Useful for identifying planning accuracy issues.
- **Actual vs Prior Period:** Trend analysis, sequential performance. Useful when budget is not meaningful (new business lines, post-acquisition).
- **Actual vs Prior Year:** Year-over-year growth analysis. Comparing against the same period last year largely controls for seasonality.

### Forecast Accuracy Analysis

Track how accurate forecasts are over time to improve planning:

```
Forecast Accuracy = 1 - (|Actual - Forecast| / |Actual|)

MAPE (Mean Absolute Percentage Error) = Average of (|Actual - Forecast| / |Actual|) across periods

Both measures are undefined when Actual = 0.
```

| Period | Forecast | Actual | Variance | Accuracy |
|--------|----------|--------|----------|----------|
| Jan    | $X       | $X     | $X (X%)  | XX%      |
| Feb    | $X       | $X     | $X (X%)  | XX%      |
| ...    | ...      | ...    | ...      | ...      |
| **Avg**|          |        | **MAPE** | **XX%**  |
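
A sketch of filling in the accuracy column and the summary row, assuming every actual is non-zero. The helper names and the three months of data are hypothetical.

```python
from statistics import mean


def abs_pct_errors(forecasts, actuals):
    """Per-period |Actual - Forecast| / |Actual|; assumes non-zero actuals."""
    return [abs(a - f) / abs(a) for f, a in zip(forecasts, actuals)]


def mape(forecasts, actuals):
    """Mean of the per-period absolute percentage errors."""
    return mean(abs_pct_errors(forecasts, actuals))


# Hypothetical monthly figures
forecasts = [95, 120, 90]
actuals = [100, 125, 80]
print([f"{1 - e:.1%}" for e in abs_pct_errors(forecasts, actuals)])  # ['95.0%', '96.0%', '87.5%']
error = mape(forecasts, actuals)
print(f"MAPE {error:.1%}, average accuracy {1 - error:.1%}")  # MAPE 7.2%, average accuracy 92.8%
```

MAPE discards the sign of each miss, so it measures the size of errors but not whether forecasts lean high or low.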

### Variance Trending

Track how variances evolve over the year to identify systematic bias:

- **Consistently favorable:** Budget may be too conservative (sandbagging)
- **Consistently unfavorable:** Budget may be too aggressive, or execution may be falling short
- **Growing unfavorable:** Deteriorating performance or unrealistic targets
- **Shrinking variance:** Forecast accuracy is improving as the year progresses (normal pattern)
- **Volatile:** Unpredictable business or poor forecasting methodology
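
These patterns can be approximated with simple rules, as in this rough sketch. It assumes signed variances where positive means favorable; the `classify_trend` function, the strict period-over-period tests, and the order of the checks are assumptions rather than a standard method.

```python
def classify_trend(variances):
    """Label a series of signed variances (assumed: positive = favorable)."""
    if len(variances) < 3:
        raise ValueError("need at least three periods")  # assumed minimum
    sizes = [abs(v) for v in variances]
    pairs = list(zip(sizes, sizes[1:]))
    all_unfavorable = all(v < 0 for v in variances)

    # Check the more specific size-based patterns before the sign-only ones
    if all_unfavorable and all(later > earlier for earlier, later in pairs):
        return "Growing unfavorable"
    if all(later < earlier for earlier, later in pairs):
        return "Shrinking variance"
    if all(v > 0 for v in variances):
        return "Consistently favorable"
    if all_unfavorable:
        return "Consistently unfavorable"
    return "Volatile"  # fallback for any series matching none of the rules above


print(classify_trend([-1, -3, -6]))    # Growing unfavorable
print(classify_trend([8, -5, 2]))      # Shrinking variance
print(classify_trend([5, -6, 4, -7]))  # Volatile
```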
